AI Fluency for Scientists (beta)

A structured program that teaches you how to approach your work in an AI-fluent way.

40 lessons · 3 hr · No completion badge

What you’ll learn

By the end of this course, you’ll be able to:

  • Get help analyzing sensitive data without sharing the data
  • Ask for answers you can check, with the code, assumptions and sources shown
  • Hand off a whole workflow, and test whether you can trust the result

Each lesson takes 2 to 7 minutes, and most of them are hands-on exercises in Claude.

What you will build

  • A workspace where Claude already knows your research, so you stop explaining it
  • An agent that finds the new papers in your field and reports to you every week
  • A five-task benchmark that shows whether a new model is better at your work

Who this course is for

Working scientists in the life sciences: bench, computational or clinical. No AI experience needed.

Lay the groundwork

Before you give an AI your work, plan how you will collaborate with it and decide what data you are comfortable sharing. By the end of this section you will understand different approaches to collaborating with AI and have rules for what you share.

Give AI the context and goals it needs

AIs tend to give generic answers unless they have context about your work. This section shows you what an AI needs to know to be helpful, and how to make that context persist between sessions. By the end of this section you will have an AI that already knows your research, your methods and your goals, plus five experiments to try with it.

Build good habits for working with AI

How you work with an AI affects the result as much as what you ask for. These habits apply to any task and any AI tool, and they keep you in control of your work and your decisions. By the end of this section you will have seven habits that get you better results from any AI tool, while the thinking and the decisions stay yours.

  • 16. Break a workflow down into steps (5 min)

    When you’re getting started with AI, it’s better to focus on small, well-defined steps, then build up to more ambitious goals as you develop your skills. It is also easier to quality-check a single step than a long and complex workflow.

    In this lesson, you will break a workflow down into steps. Each step has inputs, a process and outputs.

    One job, pulled apart

    Here is a job, as you would say it out loud: “Turn this week’s measurements of how the cells responded to the drug into one slide for lab meeting.”

    Said out loud, it sounds like one job. Nothing in the sentence says what to do first, or how you would know it went right. Pulled apart, it is four steps:

    | Step                  | Input                                 | Process                                                                 | Output                       |
    |-----------------------|---------------------------------------|-------------------------------------------------------------------------|------------------------------|
    | 1. Clean the data     | Raw measurements                      | Background readings are subtracted, and samples that failed are removed. | Clean table, removed samples |
    | 2. Run the statistics | Clean table                           | Each dose of the drug is compared with the untreated cells.             | Test results                 |
    | 3. Make the figure    | Clean table, test results             | The data are plotted and the significant differences are marked.        | Figure                       |
    | 4. Draft the slide    | Figure, test results, removed samples | A title, the figure and three lines of text are put together.           | Draft slide                  |

    Each step does one thing, and each can be checked on its own. The output of one step is exactly the input a later step needs. The list of removed samples goes to step 4, so the lab can see what was left out. The last output is a draft. You read it before anyone else sees it.
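
    If it helps to see the hand-offs, here is a minimal sketch of the four steps as four functions. The function names, field names, background value and measurements are all made up for illustration. The table does not name a statistical test, so a permutation test stands in for one, and a text bar chart stands in for the figure.

```python
from itertools import combinations
from statistics import mean


def clean(raw, background):
    """Step 1: subtract the background and set failed samples aside."""
    table = [dict(r, signal=r["signal"] - background) for r in raw if r["ok"]]
    removed = [r["sample"] for r in raw if not r["ok"]]
    return table, removed


def permutation_p(a, b):
    """Exact two-sided permutation test on the difference in means (assumed test)."""
    pooled = a + b
    observed = abs(mean(a) - mean(b))
    hits = total = 0
    for chosen in combinations(range(len(pooled)), len(a)):
        x = [pooled[i] for i in chosen]
        y = [v for i, v in enumerate(pooled) if i not in chosen]
        total += 1
        # Count relabelings at least as extreme as the observed split.
        hits += abs(mean(x) - mean(y)) >= observed - 1e-12
    return hits / total


def run_statistics(table):
    """Step 2: compare each dose with untreated cells (assumed to be dose 0)."""
    groups = {}
    for r in table:
        groups.setdefault(r["dose"], []).append(r["signal"])
    return {d: permutation_p(v, groups[0]) for d, v in groups.items() if d != 0}


def make_figure(table, tests, alpha=0.05):
    """Step 3: a text bar chart of mean signal, with * marking p < alpha."""
    lines = []
    for dose in sorted({r["dose"] for r in table}):
        avg = mean(r["signal"] for r in table if r["dose"] == dose)
        mark = " *" if tests.get(dose, 1.0) < alpha else ""
        lines.append(f"dose {dose}: {'#' * round(avg / 10)}{mark}")
    return "\n".join(lines)


def draft_slide(figure, tests, removed):
    """Step 4: a title, the figure and three lines of text."""
    text = [
        f"Doses compared with untreated cells: {len(tests)}",
        "; ".join(f"dose {d}: p = {p:.3f}" for d, p in sorted(tests.items())),
        "Removed samples: " + (", ".join(removed) or "none"),
    ]
    return {"title": "DRAFT: drug response", "figure": figure, "text": text}


# Hypothetical measurements: (sample, dose, signal, passed).
rows = [("S1", 0, 105, True), ("S2", 0, 110, True), ("S3", 0, 100, True),
        ("S4", 0, 108, True), ("S5", 10, 55, True), ("S6", 10, 60, True),
        ("S7", 10, 52, True), ("S8", 10, 58, True), ("S9", 10, 0, False)]
raw = [dict(zip(("sample", "dose", "signal", "ok"), r)) for r in rows]

table, removed = clean(raw, background=5)  # assumed background reading
tests = run_statistics(table)
figure = make_figure(table, tests)
slide = draft_slide(figure, tests, removed)
print(slide["title"], slide["figure"], *slide["text"], sep="\n")
```

    Each function takes the inputs named in its row of the table, so you can inspect one output before running the next step. With several doses you would likely also want a correction for multiple comparisons, which this sketch leaves out.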

    Try it in Claude

    In this exercise you will break one of your own workflows down into steps. Then you will ask Claude to break down the same workflow, and compare the two.

    First, on your own

    Pick a workflow you repeat and write it down.

    Now list its steps.

    1. Go to your course chat and break the workflow down again, this time with Claude, to see whether you land somewhere different. Send this prompt:

    Here is a workflow I repeat: [your workflow]

    Ask me up to five questions about how I do it. Then break it down into steps. Be extremely specific and granular in your steps. Answer in a table: the step, its inputs, its process, its outputs, and how I would check that the step went right.

    1. Answer Claude’s questions, then compare its list with yours.
    1. When the table is right, save it.

    In the same chat:

    Save the table in my folder as a file called “workflow steps.”

    Key takeaway

    When you ask AI for help with a job and it fails, break the job down into steps to find where it went wrong. For each step, name its inputs, its process, its outputs and how you would check it. Then work on one step at a time.
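
    One way to picture this habit is a small runner that checks each output before passing it on and reports the first step that fails. This is only a sketch: the names Step and first_failure, the two example steps and the readings are hypothetical, and it assumes each step feeds only the next one.

```python
from dataclasses import dataclass
from typing import Any, Callable, Optional


@dataclass
class Step:
    """Hypothetical record of one step: its name, process and check."""
    name: str
    process: Callable[[Any], Any]   # turns the step's input into its output
    check: Callable[[Any], bool]    # True if the output looks right


def first_failure(steps: list[Step], data: Any) -> Optional[str]:
    """Run the steps in order; return the first one whose check fails, or None."""
    for step in steps:
        data = step.process(data)
        if not step.check(data):
            return step.name
    return None


# Made-up steps with an assumed background reading of 5.
steps = [
    Step("subtract background",
         process=lambda xs: [x - 5 for x in xs],
         check=lambda xs: all(x >= 0 for x in xs)),
    Step("average",
         process=lambda xs: sum(xs) / len(xs),
         check=lambda avg: avg > 0),
]

# 3 - 5 is negative, so the first check fails and the average is never computed.
print(first_failure(steps, [12, 15, 3]))  # prints: subtract background
```

    Without the first check, the average would still come out positive and the bad reading could go unnoticed.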

Learn to work agentically

In a chat, you direct every step, so the AI saves you time only while you are there. This section shows you how to hand over a whole workflow, and how to know whether you can trust the result. By the end of this section you will have a tested skill that does part of your work the way you would, and an agent that reports on your field every week.

Find the edge of Claude’s evolving capabilities

AI capabilities are advancing rapidly. To be truly AI literate, you’ll need to stay adaptive, keep an experimental mindset, and learn to think bigger about what’s possible. By the end of this section you will have a first-hand sense of how far AI can go today, and a more ambitious version of one of your own ideas.

Set benchmarks for the progress that matters to you

New models come out often, and their public scores say little about your own work. This section gives you a repeatable way to measure whether AI is getting better at the tasks you care about, and to decide in advance what you will do when it is. By the end of this section you will have your own benchmark, so when a new model comes out you can tell in minutes whether it is better at your work.
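
As a rough illustration of deciding in advance, here is a minimal sketch that compares two models on five tasks you have graded yourself as pass or fail. The task names, the grades and the switching rule are assumptions made for the example, not the benchmark the course builds.

```python
# Hypothetical five-task benchmark; replace with tasks from your own work.
TASKS = ["clean data", "choose a test", "make a figure",
         "summarize a paper", "draft methods"]


def should_switch(current, new, min_gain=2):
    """Assumed rule, fixed before testing: switch only if the new model
    passes at least min_gain more tasks and fails none the current one passes."""
    regressions = [t for t in TASKS if current[t] and not new[t]]
    gain = sum(new[t] for t in TASKS) - sum(current[t] for t in TASKS)
    return gain >= min_gain and not regressions


# Made-up grades: True means you judged the answer correct.
current_model = dict(zip(TASKS, [True, False, True, False, False]))
new_model = dict(zip(TASKS, [True, True, True, True, False]))

print(should_switch(current_model, new_model))  # prints: True
```

Writing the rule down first makes it harder to move the bar after you have seen the results. Five tasks is a small sample, so it may be worth running each task more than once.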