AI Fluency for Scientists (beta)

A structured program that teaches you to use AI fluently in your scientific work.

40 lessons · 3 hr · No completion badge

What you’ll learn

By the end of this course, you’ll be able to:

  • Get help analyzing sensitive data without sharing the data
  • Ask for answers you can check, with the code, assumptions and sources shown
  • Hand off a whole workflow, and test whether you can trust the result

Each lesson takes 2 to 7 minutes, and most of them are hands-on exercises in Claude.

What you will build

  • A workspace where Claude already knows your research, so you don’t have to explain it every time
  • An agent that finds the new papers in your field and reports to you every week
  • A five-task benchmark that shows whether a new model is better at your work

Who this course is for

Working scientists in the life sciences: bench, computational or clinical. No AI experience needed.

Lay the groundwork

Before you give an AI your work, plan how you will collaborate with it and decide what data you are comfortable sharing. By the end of this section you will have a clear view of the different ways to collaborate with AI, and your own rules for what to share.

Give AI the context and goals it needs

AIs tend to give generic answers unless they have context about your work. This section shows you what an AI needs to know to be helpful, and how to make that context persist between sessions. By the end of this section you will have an AI that already knows your research, your methods and your goals, plus five experiments to try with it.

Build good habits for working with AI

How you work with an AI affects the result as much as what you ask for. These habits apply to any task and any AI tool, and they keep you in control of your work and your decisions. By the end of this section you will have seven habits that get you better results from any AI tool, while the thinking and the decisions stay yours.

Learn to work agentically

In a chat, you direct every step, so the AI saves you time only while you are there. This section shows you how to hand over a whole workflow, and how to know whether you can trust the result. By the end of this section you will have a tested skill that does part of your work the way you would, and an agent that reports on your field every week.

Find the edge of Claude's evolving capabilities

AI capabilities are advancing rapidly. To remain AI-fluent, you'll need to keep adapting, keep experimenting, and learn to think bigger about what's possible. By the end of this section you will have a first-hand sense of how far AI can go today, and a more ambitious version of one of your own ideas.

Set benchmarks for the progress that matters to you

New models come out often, and their public scores say little about your own work. This section gives you a repeatable way to measure whether AI is getting better at the tasks you care about, and to decide in advance what you will do when it is. By the end of this section you will have your own benchmark, so when a new model comes out you can tell in minutes whether it is better at your work.

  • Lesson 37: Build a small benchmark from your own work (7 min)

    Public benchmarks say little about your own work. A small benchmark of your own lets you measure whether AI is getting better at the things you care about.

    In this exercise Claude will draft a five-item benchmark for your work, you will improve it, and you will save it so that you can run it at any time.

    Try it in Claude

    Each item has two parts: an input, and what good looks like. The input is the actual material that Claude works on, such as a paragraph from a draft, written out in full. It has to be exactly the same every time you run the benchmark, or you can’t compare the results.
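    If you also keep a copy of your benchmark outside the chat, a short script can confirm that nothing has changed between runs. This is a minimal sketch, assuming you store each item as two pieces of text. The names BenchmarkItem and fingerprint, the use of a SHA-256 hash, and the sample item are all illustrative and are not part of the course or of Claude.

```python
import hashlib
from dataclasses import dataclass


@dataclass(frozen=True)
class BenchmarkItem:
    """Hypothetical layout for one item: an input and what good looks like."""
    input_text: str      # the material itself, written out in full
    passing_answer: str  # what a passing answer must contain


def fingerprint(items):
    """Return a SHA-256 hash of every input and passing criterion, in order."""
    digest = hashlib.sha256()
    for item in items:
        for part in (item.input_text, item.passing_answer):
            data = part.encode("utf-8")
            # Prefix each part with its length so text moved from one
            # field to the next still changes the hash.
            digest.update(len(data).to_bytes(8, "big"))
            digest.update(data)
    return digest.hexdigest()


# Made-up item, for illustration only.
original = [BenchmarkItem(
    "n = 3 wells from one plate, analyzed as independent samples.",
    "Points out that the wells are technical replicates.",
)]
edited = [BenchmarkItem(
    "n = 4 wells from one plate, analyzed as independent samples.",
    "Points out that the wells are technical replicates.",
)]

print(fingerprint(original) == fingerprint(list(original)))  # True
print(fingerprint(original) == fingerprint(edited))          # False
```

    Note the fingerprint next to each set of results. If two runs have different fingerprints, they used different benchmarks and you can’t compare them.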

    1. Go to your course chat. Ask Claude for a first draft:

        Based on what you know about my work, draft a five-item benchmark that would show whether AI is getting better at the things I care about. Make at least two items hard enough that you would probably fail them today.

        For each item, write out a short made-up input in full, as text, and say what a passing answer looks like. Don't just describe the input, and don't rely on any file from me.

    2. Give Claude feedback. Imagine that someone you work with proposed these items. Which ones don’t matter? Which are too easy? Where is “what good looks like” wrong? Tell Claude, and see what it changes.

    3. Replace the made-up inputs with real ones. This step is optional, but real material from your own work makes the results mean more. Use only what your sharing rules allow, because the inputs will be saved in the skill you create in the next step. You can replace any number of inputs, from one to all five.

    In the same chat:

        Replace the input for item [the item number] with this real one, and update what a passing answer looks like:

        [your real input, pasted as text]

    4. Save the benchmark as a skill. You can then run it in any chat by typing “run my benchmark.”

    In the same chat:

        Save this as a skill so that when I say “run my benchmark,” you answer all five items, grade each one, and give me a table of pass or fail with the reason. Put the five inputs and the passing criteria inside the skill, word for word, so that it runs without asking me anything. Then show me the skill.

    5. Check the skill. You should see all five inputs written out in full. If any input is only described, ask Claude to write it out and save the skill again.
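    Reading the skill by eye is usually enough, but with long inputs it is easy to miss a shortened or paraphrased passage. The last check can be sketched in a few lines, assuming you paste the skill text and your inputs into the script yourself. The function names and the two sample inputs are hypothetical.

```python
def normalize(text):
    """Collapse all whitespace so re-wrapped lines still count as a match."""
    return " ".join(text.split())


def missing_inputs(skill_text, inputs):
    """Return the numbers of items whose input is not in the skill word for word."""
    haystack = normalize(skill_text)
    return [
        number
        for number, text in enumerate(inputs, start=1)
        if normalize(text) not in haystack
    ]


# Made-up inputs, for illustration only.
inputs = [
    "Cells were treated for 24 h. Viability fell by half.",
    "n = 3 wells from one plate, analyzed as independent samples.",
]

# Item 1 is written out in full; item 2 is only described.
skill_text = """Item 1 input:
Cells were treated for 24 h.
Viability fell by half.

Item 2 input: a sentence about sample size."""

print(missing_inputs(skill_text, inputs))  # [2]
```

    Any item number in the result is one to ask Claude to write out again.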

    Key takeaway

    Build your benchmark from your own work, keep it small, and include items that Claude can’t do yet. The items Claude fails today are the ones that will show you progress.
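    One way to see why the failed items matter is to compare two runs item by item: only an item that failed before can show a gain. This is a small sketch, assuming you copy the pass or fail column from each results table. The function compare_runs and both sets of results are invented for illustration and are not real scores.

```python
def compare_runs(before, after):
    """Compare two runs given as {item number: passed?} (hypothetical format)."""
    if before.keys() != after.keys():
        raise ValueError("Both runs must cover the same items.")
    items = sorted(before)
    return {
        # Failed before, passes now: the progress you are looking for.
        "gained": [i for i in items if not before[i] and after[i]],
        # Passed before, fails now: a regression worth checking.
        "lost": [i for i in items if before[i] and not after[i]],
        # Failed both times: room left to show future progress.
        "still_failing": [i for i in items if not before[i] and not after[i]],
    }


# Invented results: items 4 and 5 are the deliberately hard ones.
old_model = {1: True, 2: True, 3: True, 4: False, 5: False}
new_model = {1: True, 2: True, 3: True, 4: True, 5: False}

print(compare_runs(old_model, new_model))
# {'gained': [4], 'lost': [], 'still_failing': [5]}
```

    A model’s answers can vary from one run to the next, so with only five items it is worth running the benchmark again before you trust a single change.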
