AI Fluency for Scientists (beta)

A structured program that teaches you how to approach your work in an AI-fluent way.

40 lessons · 3 hr · No completion badge

What you’ll learn

By the end of this course, you’ll be able to:

  • Get help analyzing sensitive data without sharing the data
  • Ask for answers you can check, with the code, assumptions and sources shown
  • Hand off a whole workflow, and test whether you can trust the result

Each lesson takes 2 to 7 minutes, and most of them are hands-on exercises in Claude.

What you will build

  • A workspace where Claude already knows your research, so you stop explaining it
  • An agent that finds the new papers in your field and reports to you every week
  • A five-task benchmark that shows whether a new model is better at your work

Who this course is for

Working scientists in the life sciences: bench, computational or clinical. No AI experience needed.

Lay the groundwork

Before you give an AI your work, plan how you will collaborate with it and decide what data you are comfortable sharing. By the end of this section you will have an understanding of the different approaches to collaborating with AI, and your own rules for what to share.
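
One possible sharing rule is to give the AI a description of your data instead of the data. Here is a minimal sketch of that idea, assuming a CSV table. The function names, column names and rows are all made up for illustration, and this is not a de-identification method.

```python
import csv
import io


def infer_type(values):
    """Hypothetical helper: label a column as number, text or empty."""
    filled = [v for v in values if v != ""]
    if not filled:
        return "empty"
    try:
        for v in filled:
            float(v)
    except ValueError:
        return "text"
    return "number"


def describe_csv(text, never_share):
    """Hypothetical helper: report the table's structure but no cell values."""
    reader = csv.DictReader(io.StringIO(text))
    rows = list(reader)
    columns = {}
    for name in reader.fieldnames:
        if name in never_share:
            continue  # Your rule: this column is not mentioned at all.
        values = [row[name] for row in rows]
        columns[name] = {"type": infer_type(values), "missing": values.count("")}
    return {"rows": len(rows), "columns": columns}


# Assumption: invented rows that stand in for a sensitive dataset.
SAMPLE = "patient_id,age,marker,site\nP01,54,1.8,north\nP02,61,,south\n"

summary = describe_csv(SAMPLE, never_share={"patient_id"})
print(summary)
```

You could paste the summary into a chat, ask for analysis code written against those columns, and run that code on the real file on your own machine.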

  • Lesson 3: Come up with starting use cases for AI (5 min)

    AI can help with almost any part of your work, so it's worth thinking through where it would be most useful to you.

    Think first, then try it in Claude

    1. Answer these on your own, before you open Claude. Your answers fill the matching blanks in the prompts, here and in later lessons.

       1. What takes too long

          Think about last week. Which parts of your work do you wish took less time?

       2. What you would do with more time

          What would you do if you had unlimited time? What do you wish you had the time to try?

       3. What stays yours

          Which parts do you want to keep doing yourself rather than delegate to AI? It might be because they need your judgment or because you want to keep your own skills sharp.

    2. Ask Claude to sharpen your answers. Open claude.ai, start a new chat, and send this prompt with the blanks filled in.

       I'm a [your role] and my work focuses on [your research area]. I'm deciding what I want to use AI for. Here are my notes.

       What takes too long: [what takes too long]
       What I would do instead: [what you would do instead]
       What I want to keep doing myself: [what you want to keep]

       Advise me on how AI can best help me in my work. Think ambitiously, and push my thinking forward.

    3. Read Claude’s advice, then sum up your own answer in two lines: what you want AI to help with, and what you will keep. Save them here, and keep a copy in case you sign out or change browsers. You will use them later to choose experiments.

    Your two lines

    What do you want AI to help with, and what will you keep?

    Key takeaway

    Know which work you want AI to help with, and which work you will keep. Write it down, and update it as you learn more.

Give AI the context and goals it needs

AIs tend to give generic answers unless they have context about your work. This section shows you what an AI needs to know to be helpful, and how to make that context persist between sessions. By the end of this section you will have an AI that already knows your research, your methods and your goals, plus five experiments to try with it.
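
A simple way to picture persistent context is to write it down once and attach it to every request. The sketch below assumes a plain text file. The file name, function names and section labels are hypothetical, and this is not how Claude itself stores context.

```python
from pathlib import Path
from tempfile import TemporaryDirectory


def save_context(path, sections):
    """Hypothetical helper: write one 'label: text' line per section."""
    lines = [f"{label}: {text}" for label, text in sections.items()]
    path.write_text("\n".join(lines), encoding="utf-8")


def build_prompt(path, request):
    """Hypothetical helper: put the saved context in front of a new request."""
    context = path.read_text(encoding="utf-8")
    return f"{context}\n\nRequest: {request}"


# A temporary folder keeps the example tidy; use a permanent one in practice.
with TemporaryDirectory() as folder:
    context_file = Path(folder) / "research_context.txt"  # Assumed file name.
    save_context(context_file, {
        "Research": "[your research area]",
        "Methods": "[your methods]",
        "Goals": "[your goals]",
    })
    # A later session only needs the file and the new request.
    prompt = build_prompt(context_file, "Suggest five experiments to try.")

print(prompt)
```

Because the context lives in one place, you update it once when your methods or goals change.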

Build good habits for working with AI

How you work with an AI affects the result as much as what you ask for. These habits apply to any task and any AI tool, and they keep you in control of your work and your decisions. By the end of this section you will have seven habits that get you better results from any AI tool, while the thinking and the decisions stay yours.

Learn to work agentically

In a chat, you direct every step, so the AI saves you time only while you are there. This section shows you how to hand over a whole workflow, and how to know whether you can trust the result. By the end of this section you will have a tested skill that does part of your work the way you would, and an agent that reports on your field every week.
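
One way to test a handed-off workflow is to run it on cases where you already know the answer. This is a minimal sketch, assuming the workflow returns a number. The log2 fold change task, the cases, the tolerance and the function names are all illustrative, and a local function stands in for the AI.

```python
import math


def handed_off_workflow(control, treated):
    """Hypothetical stand-in for the workflow you delegated to an AI."""
    return math.log2(treated / control)


def find_failures(workflow, cases, tolerance=0.01):
    """Return (inputs, expected, actual) for each case the workflow gets wrong."""
    failures = []
    for inputs, expected in cases:
        actual = workflow(*inputs)
        if not math.isclose(actual, expected, abs_tol=tolerance):
            failures.append((inputs, expected, actual))
    return failures


# Assumption: invented (control, treated) pairs with answers worked out by hand.
KNOWN_CASES = [
    ((10, 20), 1.0),   # Doubled.
    ((10, 10), 0.0),   # Unchanged.
    ((20, 5), -2.0),   # Down fourfold.
]

failures = find_failures(handed_off_workflow, KNOWN_CASES)
print(f"{len(KNOWN_CASES) - len(failures)} of {len(KNOWN_CASES)} cases passed")
# prints: 3 of 3 cases passed
```

The cases cover an increase, a decrease and no change, so a workflow that swapped control and treated would fail two of the three.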

Find the edge of Claude's evolving capabilities

AI capabilities are advancing rapidly. To stay AI-fluent, you'll need to keep adapting, keep experimenting, and think bigger about what's possible. By the end of this section you will have a first-hand sense of how far AI can go today, and a more ambitious version of one of your own ideas.

Set benchmarks for the progress that matters to you

New models come out often, and their public scores say little about your own work. This section gives you a repeatable way to measure whether AI is getting better at the tasks you care about, and to decide in advance what you will do when it is. By the end of this section you will have your own benchmark, so when a new model comes out you can tell in minutes whether it is better at your work.
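
As a rough sketch of how such a benchmark could work, score both models on the same five tasks and apply a rule you fixed before seeing the results. The task names, the 0 to 2 scale, the scores and the switching rule below are assumptions for illustration, not the course's benchmark or real results.

```python
# Assumption: decided in advance. Switch only on a gain of at least this many
# points, and only if no single task gets worse.
MIN_GAIN = 2


def compare(current, new, min_gain=MIN_GAIN):
    """Hypothetical helper: return (total gain, tasks that got worse, decision)."""
    if current.keys() != new.keys():
        raise ValueError("Both models must be scored on the same tasks.")
    gain = sum(new.values()) - sum(current.values())
    worse = [task for task in current if new[task] < current[task]]
    decision = "switch" if gain >= min_gain and not worse else "stay"
    return gain, worse, decision


# Invented scores: 0 = unusable, 1 = usable after edits, 2 = usable as is.
current_model = {"summarize paper": 1, "review protocol": 1, "write analysis code": 2,
                 "interpret figure": 0, "propose experiment": 1}
new_model = {"summarize paper": 2, "review protocol": 1, "write analysis code": 2,
             "interpret figure": 1, "propose experiment": 1}

result = compare(current_model, new_model)
print(result)  # prints: (2, [], 'switch')
```

Checking each task as well as the total keeps a higher overall score from hiding a drop on a task you depend on.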