AI Fluency for Scientists (beta)

A structured program that teaches you how to approach your work in an AI-fluent way.

40 lessons · 3 hr · No completion badge

What you’ll learn

By the end of this course, you’ll be able to:

  • Get help analyzing sensitive data without sharing the data
  • Ask for answers you can check, with the code, assumptions and sources shown
  • Hand off a whole workflow, and test whether you can trust the result

Each lesson takes 2 to 7 minutes, and most of them are hands-on exercises in Claude.

What you will build

  • A workspace where Claude already knows your research, so you stop explaining it
  • An agent that finds the new papers in your field and reports to you every week
  • A five-task benchmark that shows whether a new model is better at your work

Who this course is for

Working scientists in the life sciences: bench, computational or clinical. No AI experience needed.

Lay the groundwork

Before you give an AI your work, plan how you will collaborate with it and what data you are comfortable sharing. By the end of this section you will know several ways to collaborate with AI, and you will have rules for what you share.
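
One possible sharing rule is to give the AI the shape of a dataset but none of its values, then run the code it writes on your own machine. Here is a minimal sketch of that rule, assuming your data is a CSV file. The function names and the sample table are made up for illustration and are not part of the course.

```python
import csv
import io


def infer_type(values):
    """Hypothetical helper: label a column without revealing its values."""
    present = [v for v in values if v.strip()]
    if not present:
        return "empty"
    try:
        for v in present:
            float(v)  # raises ValueError on the first non-numeric value
    except ValueError:
        return "text"
    return "number"


def describe_schema(csv_text):
    """Hypothetical helper: return one 'column: type' line per column."""
    reader = csv.DictReader(io.StringIO(csv_text))
    rows = list(reader)
    lines = []
    for name in reader.fieldnames:
        # Short rows yield None, so treat them as blank cells.
        column = [row[name] or "" for row in rows]
        lines.append(f"{name}: {infer_type(column)}")
    return "\n".join(lines)


# Made-up table, standing in for data that stays on your machine.
sample = "sample_id,age,response\nS01,54,partial\nS02,,complete\n"
schema = describe_schema(sample)
print(schema)
# sample_id: text
# age: number
# response: text
```

Only the printed summary would go into the chat. Column names can be sensitive too, so read the summary before you share it.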

Give AI the context and goals it needs

AIs tend to give generic answers unless they have context about your work. This section shows you what an AI needs to know to be helpful, and how to make that context persist between sessions. By the end of this section you will have an AI that already knows your research, your methods and your goals, plus five experiments to try with it.

Build good habits for working with AI

How you work with an AI affects the result as much as what you ask for. These habits apply to any task and any AI tool, and they keep you in control of your work and your decisions. By the end of this section you will have seven habits that get you better results from any AI tool, while the thinking and the decisions stay yours.

  • Lesson 17: Decide roles for you and the AI (7 min)

    Working with AI doesn’t mean handing over your whole job. For each piece of work, you decide which parts stay with you and which parts the AI does. Making that decision well is called delegation.

    In this lesson you will look at five ways to divide the work between you and an AI.

    Try it in Claude

    Five roles you can take

    Here is one research workflow, divided between you and an AI in five ways. No role is best. The right one depends on the work, and on where your judgment matters most.

    | Your role | What you do | What the AI does | How it works |
    | --- | --- | --- | --- |
    | You at the front | Frame the question | Search the literature, plan the analysis, run the analysis, interpret the results, draft the write-up | You frame the question and decide what matters. The AI helps carry out what follows. |
    | You in the middle | Interpret the results | Frame the question, search the literature, plan the analysis, run the analysis, draft the write-up | You keep the one step where your judgment matters most, and protect it. |
    | You at the back | Review it | The whole workflow | The AI drafts the work from start to finish. Nothing goes out until it meets the standard you set. |
    | You running the system | Watch the results and improve the workflow | The whole workflow | For routine work that repeats. You aren’t in the workflow. You watch how well it performs, and fix the weakest step. |
    | You calibrating the system | Review the hardest cases and explain the errors | The whole workflow | The AI doesn’t know what good looks like on the hard cases. You review those, and explain what it got wrong. |

    In every role, you are still accountable for the work.

    This exercise illustrates the “You at the front” role. Your goal is to work with Claude to develop a point of view on how you will work differently a year from today. Rather than going straight to the AI, start by thinking on your own.

    1. Step away from Claude. Close the tab if it helps. Take five minutes with the question below.

    On your own, with no AI

    How might your job change over the next year, if you used AI well? Think about what it could do without being asked each time, what information it could pull in for you, where it could challenge your thinking, and what it could build, model or visualize. Rough notes are fine.

    2. Now go to your course chat. Ask Claude the same question, without showing it your notes.

    Based on what you know about my work, how might my job change over the next year, if I used AI well? Give me five ideas, one line each.

    3. Claude’s five ideas are likely sensible, and likely close to what it would tell anyone in your field. Now give it your notes.

    In the same chat:

    Before I asked you, I wrote down my own answer:

    [how your job might change, in your own words]

    Does this give you any ideas that you didn't have before? How would you build on my ideas to improve them?

    Key takeaway

    Using AI well includes deciding what your own role is. You can lead, review, keep one step for yourself, or run and calibrate the whole system. When the thinking is the point, do your own thinking first and bring in the AI second. You will see things the AI can’t, and you will judge its answer better.

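
In the “You running the system” role, you need some way to see which step is weakest. Here is a minimal sketch, assuming you spot-check the AI’s output and record a pass or fail for each step you check. The log format, function names and entries are made up for illustration.

```python
from collections import defaultdict


def pass_rates(log):
    """Hypothetical helper: share of spot checks each step passed."""
    checked = defaultdict(int)
    passed = defaultdict(int)
    for step, ok in log:
        checked[step] += 1
        if ok:
            passed[step] += 1
    return {step: passed[step] / checked[step] for step in checked}


def weakest_step(log):
    """Hypothetical helper: the step with the lowest pass rate."""
    rates = pass_rates(log)
    return min(rates, key=rates.get)


# Made-up spot checks: (workflow step, did it meet your standard?)
log = [
    ("search the literature", True),
    ("search the literature", True),
    ("run the analysis", True),
    ("run the analysis", False),
    ("interpret the results", False),
    ("interpret the results", False),
]
print(weakest_step(log))  # interpret the results
```

With only a few checks per step the rates are noisy, so treat the result as a pointer to where to look first.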

Learn to work agentically

In a chat, you direct every step, so the AI saves you time only while you are there. This section shows you how to hand over a whole workflow, and how to know whether you can trust the result. By the end of this section you will have a tested skill that does part of your work the way you would, and an agent that reports on your field every week.

Find the edge of Claude's evolving capabilities

AI capabilities are advancing rapidly. To stay AI-fluent, you’ll need to keep adapting, keep experimenting, and learn to think bigger about what’s possible. By the end of this section you will have a first-hand sense of how far AI can go today, and a more ambitious version of one of your own ideas.

Set benchmarks for the progress that matters to you

New models come out often, and their public scores say little about your own work. This section gives you a repeatable way to measure whether AI is getting better at the tasks you care about, and to decide in advance what you will do when it is. By the end of this section you will have your own benchmark, so when a new model comes out you can tell in minutes whether it is better at your work.
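
To show what deciding in advance might look like, here is a minimal sketch of a five-task comparison. It assumes you score each answer yourself from 0 to 2 and fix the decision rule before you see the new model’s results. The task names, scores, scale and threshold are all made up for illustration and are not the course’s own benchmark.

```python
def decide(current, candidate, min_gain=2):
    """Hypothetical rule: switch only if the total score rises by at least
    min_gain and no single task gets worse."""
    if current.keys() != candidate.keys():
        raise ValueError("Both models must be scored on the same tasks")
    gain = sum(candidate.values()) - sum(current.values())
    regressions = [task for task in current if candidate[task] < current[task]]
    if regressions:
        return "review: " + ", ".join(regressions)
    return "switch" if gain >= min_gain else "stay"


# Made-up scores: 0 = unusable, 1 = needs edits, 2 = usable as is.
current = {"search": 1, "plan": 1, "run": 2, "interpret": 0, "draft": 1}
candidate = {"search": 2, "plan": 1, "run": 2, "interpret": 1, "draft": 1}
print(decide(current, candidate))  # switch
```

Checking for regressions separately keeps a higher total from hiding a drop on a task you depend on.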