AI Fluency for Scientists (beta)

A structured program that teaches you to work fluently with AI in your own research.

40 lessons · 3 hr · No completion badge

What you’ll learn

By the end of this course, you’ll be able to:

  • Get help analyzing sensitive data without sharing the data
  • Ask for answers you can check, with the code, assumptions and sources shown
  • Hand off a whole workflow, and test whether you can trust the result

Each lesson takes 2 to 7 minutes, and most of them are hands-on exercises in Claude.

What you will build

  • A workspace where Claude already knows your research, so you stop explaining it
  • An agent that finds the new papers in your field and reports to you every week
  • A five-task benchmark that shows whether a new model is better at your work

Who this course is for

Working scientists in the life sciences: bench, computational or clinical. No AI experience needed.

Lay the groundwork

Before you give an AI your work, plan how you will collaborate with it and decide what data you are comfortable sharing. By the end of this section you will understand the different ways to collaborate with AI, and you will have your own rules for what to share.

Lesson 5: Decide what data you can share with AI (5 min)

Some decisions about sharing data with AI are easy. Many are not. Three questions help you decide:

  • Whose data is it?
  • Could the data identify a person?
  • Does your agreement with this tool cover this data?
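
To see how the answers might combine, here is a minimal sketch that turns the three questions into one of four outcomes: share it, change it first, ask first, or don’t share it. The function name, the extra "removable" flag and the order of the checks are all assumptions made for illustration. They are one cautious reading of the questions, not a policy.

```python
from typing import Optional


def triage(ours: Optional[bool], identifying: Optional[bool],
           covered: Optional[bool], removable: bool = False) -> str:
    """Hypothetical triage. Answer True, False, or None for "not sure".

    ours:        is the data yours (or your lab's) to share?
    identifying: could it identify a person?
    covered:     does your agreement with the tool cover it?
    removable:   assumption, not one of the three questions. True if the
                 problem part can be taken out before sharing.
    """
    # A known problem: it identifies someone, or the agreement excludes it.
    problem = identifying is True or covered is False

    if problem and not removable:
        return "Don't share it"
    # Someone else's data, or any unsure answer, goes to a person first.
    if ours is not True or identifying is None or covered is None:
        return "Ask first"
    if problem:
        return "Change it first"
    return "Share it"


print(triage(ours=True, identifying=False, covered=True))  # Share it
print(triage(ours=True, identifying=False, covered=None))  # Ask first
```

Note that "not sure" never leads to "Share it". The hard part is still answering the questions honestly, which the code cannot do for you.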

In this exercise you will work through seven cases to develop your own sharing rules.

Try it in Claude

Sort seven cases

Assume that your institution has approved using an AI tool for unpublished research, but not for patient data.

    Drag each card into a bin, or select a card and then its bin.

    • A collaborator’s unpublished data, which they emailed to you
    • A screenshot of an error message, with patient sample IDs in the background
    • Your lab’s own results from a mouse cell line, with no outside agreements
    • Human genomic data that you hold under a controlled-access agreement
    • A table from a rare disease study, with names removed but ages and dates kept
    • A result that your lab may want to patent
    • A script with a password or API key in it
    Share it
      Change it first
        Ask first
          Don’t share it

            7 cards left to sort.

Our own sort of these cases is a guide, not a rule. Your institution’s policy and your agreements decide. If you were more cautious than we were, that is fine.
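
For text such as scripts and error messages, part of "change it first" can be scripted. The sketch below masks a few patterns before you paste. The sample ID format (PT- followed by digits), the date format and the list of secret names are assumptions, so replace them with the formats your lab actually uses.

```python
import re

# Each rule is (pattern, replacement). All three formats are assumptions.
RULES = [
    # Assignments such as API_KEY = "..." or password: ...
    # Group 1 keeps the name, and the value is replaced.
    (re.compile(
        r"""(\w*(?:password|api[_-]?key|token)\w*["']?\s*[=:]\s*)("[^"]*"|'[^']*'|\S+)""",
        re.IGNORECASE), r"\1[SECRET]"),
    # Hypothetical sample ID format, e.g. PT-00417.
    (re.compile(r"\bPT-\d{3,}\b"), "[SAMPLE_ID]"),
    # Dates written as YYYY-MM-DD.
    (re.compile(r"\b\d{4}-\d{2}-\d{2}\b"), "[DATE]"),
]


def redact(text):
    """Return the masked text and the number of replacements made."""
    total = 0
    for pattern, replacement in RULES:
        text, count = pattern.subn(replacement, text)
        total += count
    return text, total


# Made-up input for illustration.
message = 'KeyError: PT-00417 drawn 2024-03-09\nAPI_KEY = "abc123"'
clean, found = redact(message)
print(clean)
# KeyError: [SAMPLE_ID] drawn [DATE]
# API_KEY = [SECRET]
```

A filter like this only catches the patterns you thought of, so read the result before you share it. It does nothing for screenshots, and it does not make a small clinical table anonymous: in a rare disease study, the columns that remain can still point to one person.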

Have Claude write the analysis, and run it yourself

1. Open claude.ai, start a new chat and paste in this prompt. It describes a sample dataset and gives Claude none of the data.

    I have a patient dataset that I can't share with you. Each row is one patient. The columns are: age in years, sex, treatment group (A or B), a blood marker at the start, the same marker at 12 weeks, and whether the patient dropped out.

    Make up a stand-in file with 40 rows in this format. Then write code that compares the change in the marker between the two groups, and test it on the stand-in file. Tell me how to run the same code on my real file, on my own computer, outside Claude.

2. Look at what you got. You should have code that runs, and you shared no data to get it. To use this on your own work, replace the list of columns with yours. Run the code outside Claude, and check error messages and results for patient or other restricted data before you paste them back.

3. Write your own sharing rules. In the same chat, paste this prompt:

    I'm a [your role] and my work focuses on [your research area]. List the kinds of material I probably handle. For each one, suggest whether to share it with an AI tool, change it first, ask first, or not share it, based on three questions: whose is it, could it identify a person, and does my agreement with the tool cover it?

    Let me correct the list. Then give it to me as a file called “sharing rules” that I can download.

4. Correct the list, then download the file. Claude doesn’t know your institution’s policy, so mark anything you aren’t sure of as “ask first.” Keep the file where you can find it, because you will give it to Claude later.
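
For comparison with what Claude gives you for the patient dataset prompt, here is a minimal sketch of the stand-in approach. Claude’s answer will differ. The column names, the value ranges, the dropout rate, the choice of a permutation test and the decision to leave out dropouts are all assumptions, and every row it writes is made up.

```python
import csv
import os
import random
import tempfile
from statistics import fmean

# Hypothetical column names; change them to match your real file.
COLUMNS = ["age", "sex", "group", "marker_start", "marker_week12", "dropped_out"]


def write_stand_in(path, n=40, seed=1):
    """Write n made-up patients. The ranges below are assumptions."""
    rng = random.Random(seed)
    with open(path, "w", newline="") as f:
        writer = csv.writer(f)
        writer.writerow(COLUMNS)
        for i in range(n):
            start = round(rng.gauss(100, 15), 1)
            dropped = rng.random() < 0.1
            # Dropouts get an empty 12-week value.
            end = "" if dropped else round(start + rng.gauss(0, 5), 1)
            writer.writerow([rng.randint(30, 75), rng.choice("FM"),
                             "A" if i % 2 == 0 else "B",
                             start, end, "yes" if dropped else "no"])


def load_changes(path):
    """Return the change in the marker (week 12 minus start) per group."""
    changes = {"A": [], "B": []}
    with open(path, newline="") as f:
        for row in csv.DictReader(f):
            # Assumption: analyze only patients who completed the study.
            if row["dropped_out"] == "yes" or not row["marker_week12"]:
                continue
            change = float(row["marker_week12"]) - float(row["marker_start"])
            changes[row["group"]].append(change)
    return changes


def compare(changes, n_perm=5000, seed=1):
    """Difference in mean change (A minus B) and a two-sided permutation p."""
    a, b = changes["A"], changes["B"]
    observed = fmean(a) - fmean(b)
    pooled = list(a) + list(b)
    rng = random.Random(seed)
    extreme = 0
    for _ in range(n_perm):
        rng.shuffle(pooled)  # reassign group labels at random
        diff = fmean(pooled[:len(a)]) - fmean(pooled[len(a):])
        if abs(diff) >= abs(observed) - 1e-12:  # tolerance for float ties
            extreme += 1
    # Adding one counts the observed labeling, so p is never zero.
    return observed, (extreme + 1) / (n_perm + 1)


# Test on the stand-in file.
path = os.path.join(tempfile.mkdtemp(), "stand_in.csv")
write_stand_in(path)
difference, p_value = compare(load_changes(path))
print(f"A minus B: {difference:.2f}, p = {p_value:.3f}")
```

To run it on real data, skip write_stand_in and pass the path of your own file to load_changes, on your own computer. Leaving out dropouts can bias the comparison if patients left for reasons related to treatment, which is the kind of assumption to ask Claude to state in its own code.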

Key takeaway

Before you share anything with an AI tool, ask whose it is, whether it could identify a person, and whether your agreement with the tool covers it.

Give AI the context and goals it needs

AI tools tend to give generic answers unless they have context about your work. This section shows you what an AI needs to know to be helpful, and how to make that context persist between sessions. By the end of this section you will have an AI that already knows your research, your methods and your goals, plus five experiments to try with it.

Build good habits for working with AI

How you work with an AI affects the result as much as what you ask for. The habits in this section apply to any task and any AI tool, and they keep you in control of your work. By the end of this section you will have seven habits that get you better results, while the thinking and the decisions stay yours.

Learn to work agentically

In a chat, you direct every step, so the AI saves you time only while you are there. This section shows you how to hand over a whole workflow, and how to know whether you can trust the result. By the end of this section you will have a tested skill that does part of your work the way you would, and an agent that reports on your field every week.

Find the edge of Claude’s evolving capabilities

AI capabilities are advancing rapidly. To stay AI-fluent, you will need to keep adapting, keep experimenting, and think bigger about what is possible. By the end of this section you will have a first-hand sense of how far AI can go today, and a more ambitious version of one of your own ideas.

Set benchmarks for the progress that matters to you

New models come out often, and their public scores say little about your own work. This section gives you a repeatable way to measure whether AI is getting better at the tasks you care about, and to decide in advance what you will do when it is. By the end of this section you will have your own benchmark, so when a new model comes out you can tell in minutes whether it is better at your work.
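
As a rough picture of what "decide in advance" can look like, the sketch below compares two models on the same five tasks and applies a rule fixed before scoring. The task names, the 0 to 2 scale, the scores and the switching rule are all hypothetical, and the course’s own benchmark may be set up differently.

```python
# Assumption: you score each answer by hand (0 = wrong, 1 = partly, 2 = right).
# Assumption: switch only for a gain of 2+ points with no task getting worse.
SWITCH_MARGIN = 2


def decide(current, candidate, margin=SWITCH_MARGIN):
    """Compare two {task: score} dicts. Return (decision, gain, worse tasks)."""
    if current.keys() != candidate.keys():
        raise ValueError("Both models must be scored on the same tasks")
    gain = sum(candidate.values()) - sum(current.values())
    worse = [task for task in current if candidate[task] < current[task]]
    decision = "switch" if gain >= margin and not worse else "stay"
    return decision, gain, worse


# Hypothetical tasks with made-up scores, for illustration only.
current = {"summarize paper": 2, "debug script": 1, "draft methods": 1,
           "propose controls": 0, "check protocol": 1}
candidate = {"summarize paper": 2, "debug script": 2, "draft methods": 1,
             "propose controls": 1, "check protocol": 1}

print(decide(current, candidate))  # ('switch', 2, [])
```

Five tasks is a small sample, so a per-task view matters as much as the total: it shows when a model gains overall but gets worse at something you depend on.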