AI Fluency for Scientists (beta)

A structured program that teaches you how to approach your work in an AI-fluent way.

40 lessons · 3 hr · No completion badge

What you’ll learn

By the end of this course, you’ll be able to:

  • Get help analyzing sensitive data without sharing the data
  • Ask for answers you can check, with the code, assumptions and sources shown
  • Hand off a whole workflow, and test whether you can trust the result

Each lesson takes 2 to 7 minutes, and most of them are hands-on exercises in Claude.

What you will build

  • A workspace where Claude already knows your research, so you stop explaining it
  • An agent that finds the new papers in your field and reports to you every week
  • A five-task benchmark that shows whether a new model is better at your work

Who this course is for

Working scientists in the life sciences: bench, computational or clinical. No AI experience needed.

Lay the groundwork

Before you give an AI your work, plan how you will collaborate with it and what data you are comfortable sharing. By the end of this section you will have a working knowledge of the different ways to collaborate with AI, and your own rules for what you share.

Give AI the context and goals it needs

AIs tend to give generic answers unless they have context about your work. This section shows you what an AI needs to know to be helpful, and how to make that context persist between sessions. By the end of this section you will have an AI that already knows your research, your methods and your goals, plus five experiments to try with it.

Build good habits for working with AI

How you work with an AI affects the result as much as what you ask for. These habits apply to any task and any AI tool, and they keep you in control of your work and your decisions. By the end of this section you will have seven habits that get you better results from any AI tool, while the thinking and the decisions stay yours.

Learn to work agentically

In a chat, you direct every step, so the AI saves you time only while you are there. This section shows you how to hand over a whole workflow, and how to know whether you can trust the result. By the end of this section you will have a tested skill that does part of your work the way you would, and an agent that reports on your field every week.

Find the edge of Claude's evolving capabilities

AI capabilities are advancing rapidly. To stay AI literate, you'll need to keep adapting, keep experimenting, and learn to think bigger about what's possible. By the end of this section you will have a first-hand sense of how far AI can go today, and a more ambitious version of one of your own ideas.

Set benchmarks for the progress that matters to you

New models come out often, and their public scores say little about your own work. This section gives you a repeatable way to measure whether AI is getting better at the tasks you care about, and to decide in advance what you will do when it is. By the end of this section you will have your own benchmark, so when a new model comes out you can tell in minutes whether it is better at your work.
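
To see what a repeatable comparison could look like, here is a minimal sketch, assuming you record each run of each task as pass or fail and give both models the same tasks. The function names, the task names, the three runs per task and the pass/fail values are all hypothetical placeholders, not course material or real results.

```python
# Hypothetical sketch: all names and pass/fail values below are placeholders.


def pass_rate(runs: list[bool]) -> float:
    """Return the fraction of runs that passed."""
    if not runs:
        raise ValueError("each task needs at least one run")
    return sum(runs) / len(runs)


def compare(old: dict[str, list[bool]], new: dict[str, list[bool]]) -> dict[str, str]:
    """Label each task better, worse or same, based on its pass rate."""
    # The comparison is only fair if both models ran the same tasks.
    if old.keys() != new.keys():
        raise ValueError("both models must run the same tasks")
    verdicts = {}
    for task in old:
        before, after = pass_rate(old[task]), pass_rate(new[task])
        if after > before:
            verdicts[task] = "better"
        elif after < before:
            verdicts[task] = "worse"
        else:
            verdicts[task] = "same"
    return verdicts


# Placeholder values: five tasks, three runs each (assumed for illustration).
old_model = {
    "task_1": [True, True, True],
    "task_2": [False, False, True],
    "task_3": [False, False, False],
    "task_4": [True, True, False],
    "task_5": [True, False, True],
}
new_model = {
    "task_1": [True, True, True],
    "task_2": [True, True, True],
    "task_3": [False, True, False],
    "task_4": [True, False, False],
    "task_5": [True, True, False],
}

for task, verdict in compare(old_model, new_model).items():
    print(task, verdict)
# task_1 same
# task_2 better
# task_3 better
# task_4 worse
# task_5 same
```

Reporting each task separately, instead of one total score, shows you when a model improves on some tasks and slips on another. With only a few runs per task, a small difference may be chance.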

  • Lesson 39: Decide what each score would change (3 min)

    A benchmark result is only useful if it changes what you do. Decide in advance what a better result would change.

    In this exercise you will write one rule, such as: “When this item passes three runs in a row, I will stop checking every plate and check one in five.” Keep any check that protects patients or that a regulator requires.

    Try it in Claude

    1. Go to your course chat. Ask for some options:

       “Run my benchmark, and look at the items you fail. If a future model passed them reliably, what could I do differently in my work? Give me three rules in this form: when this item passes this reliably, I will make this change and keep this check.”

    2. Pick the rule that matters most to you, and push back on it. What would go wrong if you acted too early? The more a mistake would cost, the more runs in a row you should ask for. Keep any check that protects patients or that a regulator requires.

    3. Save the rule. Run your benchmark again when the next model comes out.

       In the same chat:

       “Add the final rule to my benchmark skill.”
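
    A rough calculation shows why a costlier mistake calls for more runs in a row. It is a sketch, assuming the runs are independent and the model passes the item with a fixed probability $p$. The symbols $p$, $n$ (runs in a row) and $\alpha$ (the chance of a lucky streak you are willing to accept) are introduced here for illustration.

    $$
    P(\text{all } n \text{ runs pass}) = p^{\,n},
    \qquad
    p^{\,n} \le \alpha \iff n \ge \frac{\ln \alpha}{\ln p} \quad (0 < p < 1)
    $$

    For example, a model that fails one time in five ($p = 0.8$) still passes three runs in a row with probability $0.8^3 = 0.512$. To bring that chance down to $\alpha = 0.05$ you would need $n \ge \ln 0.05 / \ln 0.8 \approx 13.4$, so 14 runs. Repeated runs of the same item may not be independent, so treat the number as a guide.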

    Key takeaway

    Decide in advance what a better result would change. Then, when a new model comes out, rerun your benchmark and let your rule tell you what to do.
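
One way to let the rule tell you what to do is to write it down as data. This is a minimal sketch, assuming you keep each item's pass/fail results in order, oldest first. It uses the plate-checking rule from this lesson. The names `Rule`, `streak`, `decide` and `plate_check`, and the example histories, are hypothetical.

```python
from dataclasses import dataclass


# Hypothetical structure for: "when this item passes this reliably,
# I will make this change and keep this check."
@dataclass(frozen=True)
class Rule:
    item: str
    runs_required: int
    change: str
    keep: str


def streak(history: list[bool]) -> int:
    """Count consecutive passes, working back from the most recent run."""
    count = 0
    for passed in reversed(history):
        if not passed:
            break
        count += 1
    return count


def decide(rule: Rule, history: list[bool]) -> str:
    """Return the agreed change if the streak is long enough, else the progress so far."""
    current = streak(history)
    if current >= rule.runs_required:
        return f"Change: {rule.change}. Keep: {rule.keep}."
    return f"No change yet: {current} of {rule.runs_required} passes in a row."


rule = Rule(
    item="plate_check",  # hypothetical benchmark item name
    runs_required=3,
    change="check one plate in five",
    keep="patient-safety and regulatory checks",
)

# Placeholder histories, oldest run first.
print(decide(rule, [False, True, True]))
# No change yet: 2 of 3 passes in a row.
print(decide(rule, [True, False, True, True, True]))
# Change: check one plate in five. Keep: patient-safety and regulatory checks.
```

A single failure resets the streak, and `frozen=True` makes the rule's fields read-only, which fits the idea of fixing the threshold before you see the results.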
