AI Fluency for Scientists (beta)

A structured program that teaches you how to approach your work in an AI-fluent way.

40 lessons · 3 hr · No completion badge

What you’ll learn

By the end of this course, you’ll be able to:

  • Get help analyzing sensitive data without sharing the data
  • Ask for answers you can check, with the code, assumptions and sources shown
  • Hand off a whole workflow, and test whether you can trust the result

Each lesson takes 2 to 7 minutes, and most of them are hands-on exercises in Claude.

What you will build

  • A workspace where Claude already knows your research, so you stop explaining it
  • An agent that finds the new papers in your field and reports to you every week
  • A five-task benchmark that shows whether a new model is better at your work

Who this course is for

Working scientists in the life sciences: bench, computational or clinical. No AI experience needed.

Lay the groundwork

Before you give an AI your work, plan how you will collaborate with it and decide which data you are comfortable sharing. By the end of this section you will understand the different ways to collaborate with AI, and you will have your own rules for what to share.
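
One possible sharing rule is to give the AI the shape of a table but not its values. The sketch below is not part of the course material. It assumes your data is a CSV file, and the function names, column names and values are all hypothetical.

```python
import csv
import io


def infer_type(values):
    """Return a coarse type label for a column's non-empty values."""
    if not values:
        return "empty"
    for label, cast in (("integer", int), ("number", float)):
        try:
            for value in values:
                cast(value)  # raises ValueError if the value does not fit
            return label
        except ValueError:
            continue
    return "text"


def describe_table(csv_text):
    """Summarize a CSV as a row count, column names, types and missing counts.

    No cell values appear in the summary.
    """
    reader = csv.DictReader(io.StringIO(csv_text))
    rows = list(reader)
    lines = [f"rows: {len(rows)}"]
    for name in reader.fieldnames or []:
        cells = [(row[name] or "").strip() for row in rows]
        present = [cell for cell in cells if cell]
        missing = len(cells) - len(present)
        lines.append(f"{name}: {infer_type(present)}, {missing} missing")
    return "\n".join(lines)


# Hypothetical table, invented for illustration only.
EXAMPLE = "sample_id,age,rin\nS01,54,8.2\nS02,,7.9\nS03,61,6.5\n"

print(describe_table(EXAMPLE))
# rows: 3
# sample_id: text, 0 missing
# age: integer, 1 missing
# rin: number, 0 missing
```

You could paste a summary like this into a chat, ask for analysis code, and run that code on your own machine. Column names and counts can also be sensitive, so read the summary before you share it.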

Give AI the context and goals it needs

AIs tend to give generic answers unless they have context about your work. This section shows you what an AI needs to know to be helpful, and how to make that context persist between sessions. By the end of this section you will have an AI that already knows your research, your methods and your goals, plus five experiments to try with it.

Build good habits for working with AI

How you work with an AI affects the result as much as what you ask for. These habits apply to any task and any AI tool, and they keep you in control of your work and your decisions. By the end of this section you will have seven habits that get you better results from any AI tool, while the thinking and the decisions stay yours.

Learn to work agentically

In a chat, you direct every step, so the AI saves you time only while you are there. This section shows you how to hand over a whole workflow, and how to know whether you can trust the result. By the end of this section you will have a tested skill that does part of your work the way you would, and an agent that reports on your field every week.

  • Lesson 24: Do the work, then ask for the skill (5 min)

    A skill is a set of written instructions that Claude opens when a job matches it. One way to make a skill is to give Claude the instructions up front. Another is to do the work yourself first, then ask Claude to capture the workflow you just followed as a skill, so that you don’t have to repeat it all next time.

    In this exercise you will create a skill that edits a paragraph for clarity. You will rewrite a poorly written paragraph yourself, ask Claude to work out the rules you followed, turn those rules into a skill, and test the skill on a second paragraph.

    Try it in Claude

    First, on your own

    Rewrite the poorly written paragraph in step 1 below for clarity.

    1. Go to your course chat and give Claude both versions.

    Here is a poorly written paragraph:

    It has been widely observed by a number of investigators in the field that, with respect to the storage of samples, there are a variety of different factors, including but not limited to temperature, duration and the number of freeze-thaw cycles, which may potentially have an impact on the quality of the RNA that is subsequently extracted, and it was therefore decided that, for the purposes of the present study, an assessment of sample integrity would be performed prior to the utilization of any samples in downstream analyses, in order that samples of insufficient quality could be excluded.

    Here is my better rewrite of it:

    [your rewrite]

    Can you extrapolate the implicit rules I followed when rewriting this paragraph?

    1. Read the rules and decide whether you agree. Tell Claude which rules to change, drop or add.

    2. Ask Claude to make the skill. If Claude can’t save skills for you, ask it for a step-by-step guide.

    In the same chat:

    Make a skill so that when I say “edit for clarity” it follows those rules.

    1. Ask to see the skill. Then give Claude any feedback that would improve it.

    In the same chat:

    Show me a diagram of the skill where I can see the instructions written as markdown.

    1. Start a new chat, so that Claude can’t see your rewrite or the rules and only the skill carries over. Before you send your first message, turn memory off for this chat only, if it’s on. See how in the Help Center. You should see an empty chat.

    In the new chat:

    Here is a poorly written paragraph. Edit it for clarity.

    In terms of the microscope booking situation, it should be noted that there has been a not insignificant increase in the level of demand for the confocal over the course of the last several months, which is due to the fact that a number of new projects have been initiated, and as a consequence of this it is being proposed that a modification be made to the existing booking system whereby the maximum duration of any individual session would be limited to three hours, with the implementation of this change being anticipated to take place at the beginning of next month, subject to the receipt of feedback from users.

    Key takeaway

    When you have done a piece of work well, ask Claude to work out the rules you followed and save them as a skill. Your own work shows Claude things you would not have thought to write down.
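
Some clarity rules can be checked mechanically, which gives you a rough test of the skill’s output. This is a minimal sketch, assuming your rules include cutting filler, shortening sentences and keeping the key facts. The filler phrases come from the two practice paragraphs, while the function names, the 25-word limit and the sample rewrite are hypothetical.

```python
import re

# Padding phrases taken from the two practice paragraphs.
FILLER = [
    "it should be noted that",
    "in terms of",
    "due to the fact that",
    "with respect to",
    "for the purposes of",
    "including but not limited to",
    "not insignificant",
]
MAX_SENTENCE_WORDS = 25  # assumption: replace with your own limit


def measure(text):
    """Count words, find the longest sentence and list any filler phrases."""
    sentences = re.split(r"(?<=[.!?])\s+", text.strip())
    lowered = text.lower()
    return {
        "words": len(text.split()),
        "longest": max(len(s.split()) for s in sentences),
        "filler": [phrase for phrase in FILLER if phrase in lowered],
    }


def check_edit(before, after, must_keep):
    """Return a list of problems; an empty list means every check passed."""
    old, new = measure(before), measure(after)
    problems = []
    if new["words"] >= old["words"]:
        problems.append("not shorter")
    if new["longest"] > MAX_SENTENCE_WORDS:
        problems.append("sentence too long")
    problems += [f"filler: {p}" for p in new["filler"]]
    problems += [f"lost: {k}" for k in must_keep if k.lower() not in after.lower()]
    return problems


# Opening clause of the second practice paragraph.
BEFORE = (
    "In terms of the microscope booking situation, it should be noted that "
    "there has been a not insignificant increase in the level of demand "
    "for the confocal."
)
AFTER = "Demand for the confocal has risen."  # hypothetical rewrite

print(check_edit(BEFORE, AFTER, must_keep=["confocal", "demand"]))  # []
```

A check like this catches padding and dropped facts, but it cannot tell you whether the meaning survived, so read the edit as well.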

Find the edge of Claude's evolving capabilities

AI capabilities are advancing rapidly. To be truly AI literate, you’ll need to keep adapting, keep experimenting, and learn to think bigger about what’s possible. By the end of this section you will have a first-hand sense of how far AI can go today, and a more ambitious version of one of your own ideas.

Set benchmarks for the progress that matters to you

New models come out often, and their public scores say little about your own work. This section gives you a repeatable way to measure whether AI is getting better at the tasks you care about, and to decide in advance what you will do when it is. By the end of this section you will have your own benchmark, so when a new model comes out you can tell in minutes whether it is better at your work.
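
A five-task benchmark with a decision rule fixed in advance might look like the sketch below. It is an illustration rather than the course’s own template. The tasks, pass checks, switching margin and answers are all hypothetical, and the answers are made up rather than results from any model. It assumes you paste each model’s answers in by hand.

```python
import math


def is_number(answer, expected):
    """True if the answer parses as a number close to the expected value."""
    try:
        return math.isclose(float(answer), expected, rel_tol=1e-6)
    except ValueError:
        return False


# Hypothetical tasks: name -> (prompt, pass/fail check on the answer).
TASKS = {
    "dilution": ("mL of 10x stock for 50 mL of 1x? Number only.",
                 lambda a: is_number(a, 5)),
    "revcomp": ("Reverse complement of ATGC?",
                lambda a: a.strip().upper() == "GCAT"),
    "bonferroni": ("Bonferroni threshold for 20 tests at alpha 0.05? Number only.",
                   lambda a: is_number(a, 0.0025)),
    "translate": ("Translate ATGGCCTAA to one-letter code, without the stop.",
                  lambda a: a.strip().upper() == "MA"),
    "edit": ("In 10 words or fewer, say that confocal demand has grown.",
             lambda a: len(a.split()) <= 10 and "confocal" in a.lower()),
}
SWITCH_MARGIN = 2  # assumption: chosen before you see any new results


def passed(answers):
    """Return the names of the tasks that these answers pass."""
    return {name for name, (_, check) in TASKS.items()
            if check(answers.get(name, ""))}


def decide(current, candidate):
    """Switch only for a clear gain with no task getting worse."""
    old, new = passed(current), passed(candidate)
    if old - new:  # the candidate fails a task the current model passes
        return "keep"
    return "switch" if len(new) - len(old) >= SWITCH_MARGIN else "keep"


# Made-up answers, for illustration only.
CURRENT = {"dilution": "5", "revcomp": "TACG", "bonferroni": "0.0025",
           "translate": "MA", "edit": "Demand is up."}
CANDIDATE = {"dilution": "5", "revcomp": "GCAT", "bonferroni": "0.0025",
             "translate": "MA", "edit": "Demand for the confocal has grown."}

print(len(passed(CURRENT)), len(passed(CANDIDATE)), decide(CURRENT, CANDIDATE))
# 3 5 switch
```

Writing the checks and the margin down first keeps you from moving the bar after you see the answers. Tasks drawn from your own work, especially ones that current models still fail, will tell you more than these placeholders.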