AI Fluency for Scientists (beta)

A structured program that teaches you how to work fluently with AI in your research.

40 lessons · 3 hr · No completion badge

What you’ll learn

By the end of this course, you’ll be able to:

  • Get help analyzing sensitive data without sharing the data
  • Ask for answers you can check, with the code, assumptions and sources shown
  • Hand off a whole workflow, and test whether you can trust the result

Each lesson takes 2 to 7 minutes, and most of them are hands-on exercises in Claude.

What you will build

  • A workspace where Claude already knows your research, so you stop explaining it
  • An agent that finds the new papers in your field and reports to you every week
  • A five-task benchmark that shows whether a new model is better at your work

Who this course is for

Working scientists in the life sciences: bench, computational or clinical. No AI experience needed.

Lay the groundwork

Before you give an AI your work, plan how you will collaborate with it and decide what data you are comfortable sharing. By the end of this section you will understand several approaches to collaborating with AI, and you will have your own rules for what to share.

Give AI the context and goals it needs

AIs tend to give generic answers unless they have context about your work. This section shows you what an AI needs to know to be helpful, and how to make that context persist between sessions. By the end of this section you will have an AI that already knows your research, your methods and your goals, plus five experiments to try with it.

Build good habits for working with AI

How you work with an AI affects the result as much as what you ask for. These habits apply to any task and any AI tool, and they keep you in control of your work and your decisions. By the end of this section you will have seven habits that get you better results from any AI tool, while the thinking and the decisions stay yours.

  • Lesson 21: Find out what you have to disclose (3 min)

    Many journals, funders and institutions now have rules on the use of AI. They cover what you have to disclose, who counts as an author, and whether you may use AI when you review other people’s work. The rules differ from one organization to the next, and they change over time.

    In this exercise you will ask Claude for an overview of three journals’ AI policies. Then you will look closely at the policy of a journal you would like to submit to.

    Try it in Claude

    1. Go to your course chat. Ask Claude what journals’ policies say.

        What are three journals in my field that have published AI policies? Link me to their policies, and give me an overview of what the policy is for each.

    2. Pick a journal you would like to submit to. Ask Claude to find its AI policy and answer five questions.

       In the same chat:

        Find the AI policy of [a journal you'd like to submit to] and give me the link. Answer the five questions below from that policy only, not from what you already know.

        1. Do I have to disclose that I used AI, and where does the disclosure go?
        2. Which uses have to be disclosed, and which don't?
        3. Can an AI tool be listed as an author, and who is responsible for the content?
        4. What does it say about figures, images or data made with AI?
        5. May I use AI when I review manuscripts for them?

        For each question, give me a one-sentence answer, the exact quote it rests on, and the heading of the section the quote is in. If the document doesn't answer a question, say so, and tell me which other document might.

    3. Open the policy and find each quote. Claude’s answers tell you where to look. The policy is the source.

    These rules change often. Read the policy again each time you submit.

    Key takeaway

    Before you submit work that AI helped with, read the AI policy of the journal or funder yourself. Disclose what it asks for, in the place it asks for it. You are responsible for the content, however it was made.
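
If you are comfortable with a little code, the quote check in the exercise above can be partly automated. This is a minimal sketch, assuming you have pasted the policy in as plain text. The function names are hypothetical, and the policy text and quotes are invented placeholders, not any journal’s real wording.

```python
import re

# Map curly quotes to straight ones so typography alone does not cause a miss.
STRAIGHTEN = str.maketrans({
    "\u2018": "'", "\u2019": "'", "\u201c": '"', "\u201d": '"',
})


def normalize(text):
    """Straighten quotes, collapse whitespace and lowercase (hypothetical helper)."""
    return re.sub(r"\s+", " ", text.translate(STRAIGHTEN)).strip().lower()


def check_quotes(policy_text, quotes):
    """Return {question number: True if its quote appears in the policy}."""
    policy = normalize(policy_text)
    results = {}
    for number, quote in quotes.items():
        needle = normalize(quote)
        # An empty quote would match anything, so count it as not found.
        results[number] = bool(needle) and needle in policy
    return results


# Assumption: invented placeholder text. Paste the real policy here.
policy_text = """Authors must describe any use of AI tools
in the Methods section. Authors are responsible for all content."""

# Assumption: invented quotes, keyed by question number.
quotes = {
    1: "Authors must describe any use of AI tools in the Methods section.",
    3: "AI tools may be credited as co-authors.",
}

for number, found in check_quotes(policy_text, quotes).items():
    print(number, "found" if found else "NOT FOUND")
# 1 found
# 3 NOT FOUND
```

A match shows only that the words are in the policy, not that Claude read them correctly, so you still need to read each passage in context. A miss may mean the quote was paraphrased or invented, or that copying from a PDF changed the text.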

Learn to work agentically

In a chat, you direct every step, so the AI saves you time only while you are there. This section shows you how to hand over a whole workflow, and how to know whether you can trust the result. By the end of this section you will have a tested skill that does part of your work the way you would, and an agent that reports on your field every week.

Find the edge of Claude's evolving capabilities

AI capabilities are advancing rapidly. To stay AI-fluent, you'll need to keep adapting, keep experimenting, and think bigger about what's possible. By the end of this section you will have a first-hand sense of how far AI can go today, and a more ambitious version of one of your own ideas.

Set benchmarks for the progress that matters to you

New models come out often, and their public scores say little about your own work. This section gives you a repeatable way to measure whether AI is getting better at the tasks you care about, and to decide in advance what you will do when it is. By the end of this section you will have your own benchmark, so when a new model comes out you can tell in minutes whether it is better at your work.
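
To make the idea concrete, here is a minimal sketch of comparing two models on a five-task benchmark with a decision rule fixed in advance. It is one possible setup, not the course’s method. The task names, the 0 to 2 scoring scale, the threshold and the scores are all hypothetical placeholders, not real results.

```python
# Assumption: you score each answer yourself (0 = wrong, 1 = partly right, 2 = right).
# Assumption: the rule is fixed before testing. Switch only if the total rises
# by at least MIN_GAIN points and no single task gets worse.
MIN_GAIN = 2


def compare(current, candidate, min_gain=MIN_GAIN):
    """Apply the preset rule to two {task: score} dicts (hypothetical helper)."""
    if current.keys() != candidate.keys():
        raise ValueError("Both models must be scored on the same tasks")
    gain = sum(candidate.values()) - sum(current.values())
    regressions = [task for task in current if candidate[task] < current[task]]
    return {
        "gain": gain,
        "regressions": regressions,
        "switch": gain >= min_gain and not regressions,
    }


# Invented placeholder tasks and scores. Replace them with your own.
current_model = {
    "summarize paper": 1,
    "debug script": 2,
    "pick statistical test": 1,
    "troubleshoot protocol": 0,
    "draft methods": 1,
}
new_model = {
    "summarize paper": 2,
    "debug script": 2,
    "pick statistical test": 1,
    "troubleshoot protocol": 1,
    "draft methods": 2,
}

print(compare(current_model, new_model))
# {'gain': 3, 'regressions': [], 'switch': True}
```

Writing the rule down first keeps you from moving the bar after you see the scores. Five tasks is a small sample and model answers can vary between runs, so treat a narrow gain as a reason to retest rather than as proof.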