AI Fluency for Scientists (beta)

A structured program that teaches you how to approach your work in an AI-fluent way.

40 lessons · 3 hr · No completion badge

What you’ll learn

By the end of this course, you’ll be able to:

  • Get help analyzing sensitive data without sharing the data
  • Ask for answers you can check, with the code, assumptions and sources shown
  • Hand off a whole workflow, and test whether you can trust the result

Each lesson takes 2 to 7 minutes, and most of them are hands-on exercises in Claude.

What you will build

  • A workspace where Claude already knows your research, so you stop explaining it
  • An agent that finds the new papers in your field and reports to you every week
  • A five-task benchmark that shows whether a new model is better at your work

Who this course is for

Working scientists in the life sciences: bench, computational or clinical. No AI experience needed.

Lay the groundwork

Before you give an AI your work, plan how you will collaborate with it and decide what data you are comfortable sharing. By the end of this section you will understand different approaches to collaborating with AI, and you will have rules for what you share.
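
One possible rule is to share the shape of a dataset and keep the values to yourself. Here is a minimal sketch of that idea, assuming your data is a CSV file. The `describe_columns` helper and the sample rows are hypothetical, and this is only one way to do it, not necessarily the one the lessons teach.

```python
import csv
import io


def is_number(value):
    """Return True if the text can be parsed as a number."""
    try:
        float(value)
        return True
    except ValueError:
        return False


def describe_columns(csv_text):
    """Hypothetical helper: report each column's name, type and missing count.

    No cell values are copied into the result.
    """
    reader = csv.DictReader(io.StringIO(csv_text))
    rows = list(reader)
    summary = []
    for column in reader.fieldnames:
        # Assumption: an empty cell means the value is missing.
        present = [row[column] for row in rows if row[column]]
        if not present:
            kind = "empty"
        elif all(is_number(value) for value in present):
            kind = "numeric"
        else:
            kind = "text"
        summary.append(f"{column}: {kind}, {len(rows) - len(present)} missing")
    return summary


# Made-up rows, for illustration only.
sample = "sample_id,age,group\nA01,54,control\nA02,,treated\n"
print("\n".join(describe_columns(sample)))
# sample_id: text, 0 missing
# age: numeric, 1 missing
# group: text, 0 missing
```

You could paste a summary like this into a chat, ask for analysis code, and run that code on your own machine. Column names can be sensitive too, so read the summary before you share it.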

Give AI the context and goals it needs

AIs tend to give generic answers unless they have context about your work. This section shows you what an AI needs to know to be helpful, and how to make that context persist between sessions. By the end of this section you will have an AI that already knows your research, your methods and your goals, plus five experiments to try with it.

Build good habits for working with AI

How you work with an AI affects the result as much as what you ask for. These habits apply to any task and any AI tool, and they keep you in control of your work and your decisions. By the end of this section you will have seven habits that get you better results from any AI tool, while the thinking and the decisions stay yours.

Learn to work agentically

In a chat, you direct every step, so the AI saves you time only while you are there. This section shows you how to hand over a whole workflow, and how to know whether you can trust the result. By the end of this section you will have a tested skill that does part of your work the way you would, and an agent that reports on your field every week.

Find the edge of Claude’s evolving capabilities

AI capabilities are advancing rapidly. To be truly AI literate, you’ll need to stay adaptive, keep an experimental mindset, and learn to think bigger about what’s possible. By the end of this section you will have a first-hand sense of how far AI can go today, and a more ambitious version of one of your own ideas.

  • 31. Find the limit: try something you expect to fail (5 min)

    A task that AI failed at when you last tried it is often one it can do today. This lesson teaches you to test that for yourself: give the newest model a hard task in one short prompt and see how far it gets.

    First, read how Claude designed a working electronic device. Then ask it to design one for your lab.

    Read, then try it in Claude

    From a short prompt to a working speakerphone

    Anthropic’s science team. Earlier Claude models could not reliably lay out a circuit board. Anthropic tried again with a newer model and a short prompt for a speakerphone. Working in a circuit board company’s design software, Claude drew the circuit, laid out the board, designed the case, and wrote the firmware. Engineers built the prototype, and it worked with no fixes to the circuit. The prototype was not validated or certified.

    Anthropic has a commercial relationship with this company.

    1. Start a new chat and choose the most capable model in your list. You are looking for the limit of what Claude can do.

    2. Pick a device and send its prompt as it is, without adding detail.

    Freezer alarm: sounds when the freezer warms up.

    Design a freezer alarm: a small device that reads a temperature probe in a −80 °C freezer and sounds an alarm if it rises above −70 °C. Give me the circuit diagram, parts list, case, and firmware.

    3. Ask one question from your own experience. You know how a device like this gets used, and what can go wrong. The engineers in the post asked of one device, “Will it work if there is no battery?”

    In the same chat:

    [your question, such as: what happens in a power cut?]

    4. See how far it got. What did Claude finish, and what is missing? Have an engineer check the design before anyone builds it, and don’t rely on it to protect samples or equipment.

    Key takeaway

    What AI can do keeps changing, and it keeps getting better. If it couldn’t do something the last time you tried, try again on the newest model.

    Go deeper

    • Coming soon: Why does the pace of AI feel so fast? Does it feel like the pace of AI is speeding up? Learn why that is, and develop an instinct for how it will progress from here.

Set benchmarks for the progress that matters to you

New models come out often, and their public scores say little about your own work. This section gives you a repeatable way to measure whether AI is getting better at the tasks you care about, and to decide in advance what you will do when it is. By the end of this section you will have your own benchmark, so when a new model comes out you can tell in minutes whether it is better at your work.
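
A personal benchmark can be as small as a fixed set of tasks, a way to score the answers, and a decision rule written down before you run it. Here is a minimal sketch, assuming each task has one short correct answer and that you paste in each model’s replies by hand. The five tasks, the exact-match scoring, the `MIN_GAIN` threshold and the sample replies are all hypothetical placeholders for your own.

```python
# Hypothetical tasks: name -> (prompt, expected answer). Swap in your own work.
TASKS = {
    "dilution": ("How many µL of 10 mM stock make 1 mL at 100 µM? Number only.", "10"),
    "revcomp": ("Give the reverse complement of ATGC.", "GCAT"),
    "codon": ("Which amino acid does ATG encode? One word.", "methionine"),
    "gc": ("What percent of GGCA is G or C? Number only.", "75"),
    "kelvin": ("Convert -80 °C to kelvin. Number only.", "193.15"),
}

# Assumed decision rule, fixed before testing: switch only if the new model
# gets at least this many more tasks right than the current one.
MIN_GAIN = 2


def score(replies):
    """Count replies that match the expected answer, ignoring case and outer spaces."""
    return sum(
        replies.get(name, "").strip().lower() == expected.lower()
        for name, (_prompt, expected) in TASKS.items()
    )


def decide(current_replies, new_replies):
    """Apply the rule chosen in advance and return 'switch' or 'stay'."""
    gain = score(new_replies) - score(current_replies)
    return "switch" if gain >= MIN_GAIN else "stay"


# Made-up replies, not results from any real model.
current = {"dilution": "10", "revcomp": "TACG", "codon": "Methionine",
           "gc": "75", "kelvin": "193"}
new = {"dilution": "10", "revcomp": "GCAT", "codon": "methionine",
       "gc": "75", "kelvin": "193.15"}

print(score(current), score(new), decide(current, new))  # 3 5 switch
```

Exact matching only suits short answers. For open-ended tasks you would likely grade each reply yourself against criteria written in advance, and with only five tasks a one-point difference may be chance.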