AI Fluency for Scientists (beta)

A structured program that teaches you how to approach your work in an AI-fluent way.

40 lessons · 3 hr · No completion badge

What you’ll learn

By the end of this course, you’ll be able to:

  • Get help analyzing sensitive data without sharing the data
  • Ask for answers you can check, with the code, assumptions and sources shown
  • Hand off a whole workflow, and test whether you can trust the result

Each lesson takes 2 to 7 minutes, and most of them are hands-on exercises in Claude.

What you will build

  • A workspace where Claude already knows your research, so you stop explaining it
  • An agent that finds the new papers in your field and reports to you every week
  • A five-task benchmark that shows whether a new model is better at your work

Who this course is for

Working scientists in the life sciences: bench, computational or clinical. No AI experience needed.

Lay the groundwork

Before you give an AI your work, plan how you will collaborate with it and which data you are comfortable sharing. By the end of this section you will understand the different approaches to collaborating with AI and have your own rules for what to share.

Give AI the context and goals it needs

AIs tend to give generic answers unless they have context about your work. This section shows you what an AI needs to know to be helpful, and how to make that context persist between sessions. By the end of this section you will have an AI that already knows your research, your methods and your goals, plus five experiments to try with it.

  • Lesson 12: Give Claude a space to work (3 min)

    You can give Claude standing instructions. Claude already has a built-in set, called its system prompt, which Anthropic publishes so you can read it. The system prompt is part of Claude’s context, so it is sent along with every message you send.

    You can also write global instructions, which Claude reads in every chat. Other ways to give Claude standing instructions are more flexible. These include:

    • A folder with files that Claude can reference. It can be a Claude project, a connected third-party cloud drive, or a folder on your computer. Use this approach for context you want Claude to access selectively.
    • A skill. This is a set of standing instructions you can trigger when helpful.
    • Claude’s memory. If it is turned on, Claude takes notes on important things you share and includes those notes in its context.

    What is included in Claude's context window?

    What                   Who writes it, and when Claude reads it
    System prompt          Anthropic writes it. It is in every chat.
    Global instructions    You write them. They are in every chat.
    Memory                 Claude writes the notes, if memory is turned on. They are in every chat.
    A folder with files    You and Claude write them. Claude reads a file when the task needs it. In a Claude project, it can read all of them in every chat.
    A skill                Instructions for one kind of job. Claude loads them when the skill is triggered.
    Your message           You write it. It comes after the standing instructions.

    The system prompt, your global instructions and memory take up room in every chat. A skill takes up little room until it is used. Files also take up little room until Claude reads them, unless they are in a Claude project.
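
    If you like to see ideas as code, here is a toy model of what fills the context window. It is a minimal sketch, not how Claude actually works. The function names and all the text are made up, word count stands in for room used, an unused skill or file takes up little room (one word each in this sketch), and a project is assumed to load all of its files.

```python
# Toy model only: every name and string below is a made-up placeholder.
ALWAYS_LOADED = {
    "system_prompt": "Be helpful and accurate.",
    "global_instructions": "Show code, assumptions and sources.",
    "memory": "The user studies zebrafish heart regeneration.",
}
SKILLS = {"figure_legend": "Write legends in the style of the lab."}
FILES = {
    "methods.txt": "Imaging protocol, staining steps and analysis settings.",
    "goals.txt": "Submit the regeneration paper this year.",
}


def build_context(message, triggered_skills=(), needed_files=(), in_project=False):
    """Return the pieces of text loaded for one chat, with the message last."""
    parts = list(ALWAYS_LOADED.values())  # present in every chat
    parts += [SKILLS[name] for name in triggered_skills]  # only when triggered
    # Assumption: a project loads every file, a folder only the needed ones.
    file_names = list(FILES) if in_project else needed_files
    parts += [FILES[name] for name in file_names]
    # An unused skill or file takes up little room: one word each in this sketch.
    used = (*triggered_skills, *file_names)
    parts += [name for name in (*SKILLS, *FILES) if name not in used]
    parts.append(message)  # comes after the standing instructions
    return parts


def room_used(parts):
    """Count words as a rough stand-in for room in the context window."""
    return sum(len(part.split()) for part in parts)


question = "Summarize my goals."
bare = build_context(question)
folder = build_context(question, needed_files=["goals.txt"])
project = build_context(question, in_project=True)
print(room_used(bare), room_used(folder), room_used(project))  # 21 26 32
```

    In this toy model the folder version loads only the file the question needs, while the project version also carries the methods file.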

    Try it in Claude

    In this exercise you will set up a folder with files where Claude can track important context about your work.

    1. Go to your course chat and send this prompt:

    My goal is to ensure you have the context you need about my work, my goals, my preferences, etc. without me having to tell you every time. I would like to set this up as a folder structure that you have read and write access to. First, give me three different options for where we can create this folder.

    2. Have a conversation with Claude. Ask any clarifying questions, and continue until Claude has set up a set of folders for you. If you want it to connect to a third-party cloud provider, ask it for a step-by-step guide.

    3. Don’t worry about getting the folder structure exactly right. It’s very easy to change later.
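
    To give a sense of what you might end up with, here is a minimal sketch of one possible layout for a folder on your computer. The folder and file names are hypothetical, chosen to match the work, goals and preferences in the prompt, and the structure Claude suggests may well differ.

```python
import tempfile
from pathlib import Path

# Hypothetical layout: relative file path -> starter text.
LAYOUT = {
    "README.md": "Index: what each folder holds and when to read it.\n",
    "work/projects.md": "Current projects and methods.\n",
    "goals/goals.md": "Short-term and long-term goals.\n",
    "preferences/style.md": "How answers should be written.\n",
}


def create_workspace(root):
    """Create any missing files under root and return their relative paths."""
    created = []
    for relative_path, starter_text in LAYOUT.items():
        path = root / relative_path
        path.parent.mkdir(parents=True, exist_ok=True)
        if not path.exists():  # never overwrite notes that are already there
            path.write_text(starter_text, encoding="utf-8")
            created.append(relative_path)
    return created


# A temporary location for trying it out; use a real folder to keep the files.
workspace = Path(tempfile.mkdtemp()) / "claude-workspace"
first_run = create_workspace(workspace)
second_run = create_workspace(workspace)
print(len(first_run), len(second_run))  # 4 0
```

    A short index file at the top is one way to help Claude decide which folder to open without reading everything.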

    Key takeaway

    You likely have context that is relevant to some, but not all, of your conversations. Claude can keep this context organized in folders and pull it in only when it is relevant.

Build good habits for working with AI

How you work with an AI affects the result as much as what you ask for. These habits apply to any task and any AI tool, and they keep you in control of your work and your decisions. By the end of this section you will have seven habits that get you better results from any AI tool, while the thinking and the decisions stay yours.

Learn to work agentically

In a chat, you direct every step, so the AI saves you time only while you are there. This section shows you how to hand over a whole workflow, and how to know whether you can trust the result. By the end of this section you will have a tested skill that does part of your work the way you would, and an agent that reports on your field every week.

Find the edge of Claude's evolving capabilities

AI capabilities are advancing rapidly. To stay AI-fluent, you’ll need to keep adapting, keep an experimental mindset, and learn to think bigger about what’s possible. By the end of this section you will have a first-hand sense of how far AI can go today, and a more ambitious version of one of your own ideas.

Set benchmarks for the progress that matters to you

New models come out often, and their public scores say little about your own work. This section gives you a repeatable way to measure whether AI is getting better at the tasks you care about, and to decide in advance what you will do when it is. By the end of this section you will have your own benchmark, so when a new model comes out you can tell in minutes whether it is better at your work.
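
As a rough preview, a personal benchmark could be as small as five tasks, a grade for each, and a rule you fix before you see the results. This is a minimal sketch, not the course’s own method. The task names, the pass/fail grading, the switching rule and the grades are all made-up placeholders.

```python
# Hypothetical tasks; replace them with five from your own work.
TASKS = [
    "summarize a paper",
    "debug an analysis script",
    "critique a protocol",
    "choose a statistical test",
    "draft a figure legend",
]
MIN_GAIN = 2  # assumed rule, decided before testing the new model


def decide(current, candidate):
    """Compare pass/fail grades (1 or 0 per task) and apply the preset rule."""
    gain = sum(candidate[t] for t in TASKS) - sum(current[t] for t in TASKS)
    regressions = [t for t in TASKS if candidate[t] < current[t]]
    # Switch only on a clear gain with no task getting worse.
    return "switch" if gain >= MIN_GAIN and not regressions else "stay"


# Placeholder grades for illustration, not real results.
current_model = dict(zip(TASKS, [1, 0, 1, 0, 0]))
new_model = dict(zip(TASKS, [1, 1, 1, 1, 0]))
print(decide(current_model, new_model))  # switch
```

Fixing the rule first keeps you from adjusting it to fit the result you were hoping for.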