AI Fluency for Scientists (beta)

A structured program that teaches you how to approach your work in an AI-fluent way.

40 lessons · 3 hr · No completion badge

What you’ll learn

By the end of this course, you’ll be able to:

  • Get help analyzing sensitive data without sharing the data
  • Ask for answers you can check, with the code, assumptions and sources shown
  • Hand off a whole workflow, and test whether you can trust the result

Each lesson takes 2 to 7 minutes, and most of them are hands-on exercises in Claude.

What you will build

  • A workspace where Claude already knows your research, so you stop explaining it
  • An agent that finds the new papers in your field and reports to you every week
  • A five-task benchmark that shows whether a new model is better at your work

Who this course is for

Working scientists in the life sciences: bench, computational or clinical. No AI experience needed.

Lay the groundwork

Before you give an AI your work, plan how you will collaborate with it and decide what data you are comfortable sharing. By the end of this section you will understand different ways to collaborate with AI, and you will have your own rules for what to share.
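
One possible way to put a sharing rule into practice is to give the AI a description of a table instead of its contents. This is a minimal sketch, not a method from the course: the names NEVER_SHARE, infer_type and describe_table, the column names and the sample rows are all hypothetical.

```python
import csv
import io

# Assumption: a hypothetical rule listing columns to leave out entirely.
NEVER_SHARE = {"patient_id", "birth_date"}


def infer_type(values):
    """Return "number" if every value parses as a float, else "text"."""
    try:
        for value in values:
            float(value)
    except ValueError:
        return "text"
    return "number"


def describe_table(csv_text, never_share=NEVER_SHARE):
    """List the row count and each column's type, with no cell values."""
    reader = csv.DictReader(io.StringIO(csv_text))
    rows = list(reader)
    lines = [f"{len(rows)} rows"]
    for column in reader.fieldnames:
        if column in never_share:
            continue  # excluded by the rule above
        values = [row[column] for row in rows if row[column]]
        lines.append(f"{column}: {infer_type(values)}")
    return "\n".join(lines)


# Hypothetical sample data, for illustration only.
example = "patient_id,group,marker_level\nA1,control,0.8\nA2,treated,1.4\n"
print(describe_table(example))
# 2 rows
# group: text
# marker_level: number
```

You could share a description like this, ask for analysis code, and run that code on your own machine. Column names and row counts can also be sensitive, so read the output before you share it.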

Give AI the context and goals it needs

AIs tend to give generic answers unless they have context about your work. This section shows you what an AI needs to know to be helpful, and how to make that context persist between sessions. By the end of this section you will have an AI that already knows your research, your methods and your goals, plus five experiments to try with it.

Build good habits for working with AI

How you work with an AI affects the result as much as what you ask for. These habits apply to any task and any AI tool, and they keep you in control of your work and your decisions. By the end of this section you will have seven habits that get you better results from any AI tool, while the thinking and the decisions stay yours.

Learn to work agentically

In a chat, you direct every step, so the AI saves you time only while you are there. This section shows you how to hand over a whole workflow, and how to know whether you can trust the result. By the end of this section you will have a tested skill that does part of your work the way you would, and an agent that reports on your field every week.

  • Lesson 28: Give Claude an outcome, not instructions (3 min)

    When you give Claude steps, it does the job the way you would. When you give it the outcome you want, it can choose a method that you might not have thought of.

    Here is a real case. A university lab had to choose which genes to test in a screen for primary cilia, the antenna-like structures on cells. One focused screen can cost upwards of $20,000, so labs test only a limited list of genes. The usual method is to go through the literature and add candidates to a spreadsheet one at a time. The lab tried a different approach: it gave Claude the goal and asked what should be studied.

    In this exercise you will give Claude the same problem both ways and compare the results.

    Try it in Claude

    1. Start a new chat. Before you send your first message, turn memory off for this chat only, if it’s on. See how in the Help Center. Then give Claude the steps, which are the usual method written as instructions.

    The steps:

    Search for recent review papers on primary cilia formation in human cells. List the genes they mention. Rank the genes by how many papers mention them. Give me the top 15 in a table, with a one-line reason and a citation for each.

    1. Start a second new chat, so that Claude can’t see the first list. Before you send your first message, turn memory off for this chat only, if it’s on. See how in the Help Center. This time give it the outcome, and say what success looks like.

    The outcome:

    I'm planning a focused genetic screen to learn what controls primary cilia formation in human cells. The screen is expensive, so I can only test 15 genes. It will be a success if the genes turn out to matter and at least some of them are new to the field.

    Choose the 15 genes however you think best. Give me a table with a one-line reason for each, and tell me how you went about it.

    1. Compare the two lists. How many genes are on both? What did Claude consider the second time that the steps left no room for? Which list would you spend $20,000 on?

    Neither way is always better. Give steps when the method matters, such as a protocol that must be the same every time. Give the outcome when you can say what success looks like and you are open to a better method.

    The lab’s own setup went further than a chat: Claude worked from a map of how molecules relate to each other. When Anthropic wrote up the story, the lab was still testing whether Claude’s picks beat the spreadsheet. The lab is featured through Anthropic’s AI for Science program, which gives researchers free API credits.

    Key takeaway

    Steps get you your own method, done faster. An outcome, with a clear picture of success, leaves room for a better one.
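
Two parts of this exercise are mechanical enough to write down: the ranking rule in the steps prompt, and the comparison of the two lists. This is a minimal sketch, assuming you already have the genes each paper mentions. The function names and the GENE_A to GENE_E labels are hypothetical placeholders, and breaking ties alphabetically is an assumption.

```python
from collections import Counter


def normalize(genes):
    """Return a set of uppercase names. This does not resolve gene aliases."""
    return {gene.strip().upper() for gene in genes}


def rank_by_mentions(papers, top_n=15):
    """Rank genes by how many papers mention them."""
    counts = Counter()
    for genes in papers:
        counts.update(normalize(genes))  # a set, so each paper counts once
    # Assumption: ties are broken alphabetically.
    ranked = sorted(counts.items(), key=lambda item: (-item[1], item[0]))
    return [gene for gene, _ in ranked[:top_n]]


def compare_lists(steps_list, outcome_list):
    """Split two gene lists into shared and unique names."""
    steps, outcome = normalize(steps_list), normalize(outcome_list)
    return {
        "both": sorted(steps & outcome),
        "steps_only": sorted(steps - outcome),
        "outcome_only": sorted(outcome - steps),
    }


# Hypothetical placeholder data: one list of genes per paper.
papers = [
    ["GENE_A", "GENE_B"],
    ["gene_a", "GENE_C"],
    ["GENE_A", "GENE_B", "GENE_B"],
]
steps_list = rank_by_mentions(papers, top_n=3)
outcome_list = ["GENE_B", "GENE_D", "GENE_E"]

print(steps_list)  # ['GENE_A', 'GENE_B', 'GENE_C']
print(compare_lists(steps_list, outcome_list)["both"])  # ['GENE_B']
```

The ranking can only return genes that a paper already mentions, and it puts the most-mentioned ones first. That is one reason the steps leave little room for genes that are new to the field.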


Find the edge of Claude's evolving capabilities

AI capabilities are advancing rapidly. To stay AI-fluent, you'll need to keep adapting, keep experimenting, and think bigger about what's possible. By the end of this section you will have a first-hand sense of how far AI can go today, and a more ambitious version of one of your own ideas.

Set benchmarks for the progress that matters to you

New models come out often, and their public scores say little about your own work. This section gives you a repeatable way to measure whether AI is getting better at the tasks you care about, and to decide in advance what you will do when it is. By the end of this section you will have your own benchmark, so when a new model comes out you can tell in minutes whether it is better at your work.
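
As a rough sketch of what deciding in advance could look like, the code here compares two models on the same five tasks and applies a rule fixed before any scoring. The 0 to 2 scale, the MIN_GAIN threshold, the no-regression rule, the task names and the scores are all assumptions for illustration, not the course's benchmark.

```python
# Assumption: switch only if the total score rises by at least this much.
MIN_GAIN = 2


def compare_models(current, candidate, min_gain=MIN_GAIN):
    """Compare per-task scores and apply the rule set in advance."""
    if current.keys() != candidate.keys():
        raise ValueError("Score both models on the same tasks.")
    changes = {task: candidate[task] - current[task] for task in current}
    gain = sum(changes.values())
    regressions = sorted(task for task, change in changes.items() if change < 0)
    # Assumption: any task that gets worse blocks the switch.
    switch = gain >= min_gain and not regressions
    return {"gain": gain, "regressions": regressions, "switch": switch}


# Hypothetical scores: 0 = wrong, 1 = usable with edits, 2 = usable as is.
current = {"task_1": 1, "task_2": 2, "task_3": 0, "task_4": 1, "task_5": 1}
candidate = {"task_1": 2, "task_2": 2, "task_3": 1, "task_4": 1, "task_5": 2}

print(compare_models(current, candidate))
# {'gain': 3, 'regressions': [], 'switch': True}
```

Five tasks is a small sample and answers can vary between runs, so it may help to run each task more than once and keep the prompts the same for every model.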