AI Fluency for Scientists (beta)

A structured program that teaches you how to approach your work in an AI-fluent way.

40 lessons · 3 hr · No completion badge

What you’ll learn

By the end of this course, you’ll be able to:

  • Get help analyzing sensitive data without sharing the data
  • Ask for answers you can check, with the code, assumptions and sources shown
  • Hand off a whole workflow, and test whether you can trust the result

Each lesson takes 2 to 7 minutes, and most of them are hands-on exercises in Claude.

What you will build

  • A workspace where Claude already knows your research, so you stop explaining it
  • An agent that finds the new papers in your field and reports to you every week
  • A five-task benchmark that shows whether a new model is better at your work

Who this course is for

Working scientists in the life sciences: bench, computational or clinical. No AI experience needed.

Lay the groundwork

Before you give an AI your work, plan how you will collaborate with it and decide what data you are comfortable sharing. By the end of this section you will understand several approaches to collaborating with AI, and you will have your own rules for what to share.
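
One possible sharing rule is “describe the data, but keep the values”. Here is a minimal sketch of that rule, assuming your data is a CSV table. It reports column names, rough types and missing counts, which is often enough for an AI to draft analysis code that you then run yourself. The function names and the two example rows are made up for illustration and are not part of the course.

```python
import csv
import io


def infer_type(values):
    """Hypothetical helper: label a column 'number', 'text' or 'empty'."""
    filled = [v for v in values if v != ""]
    if not filled:
        return "empty"
    try:
        for v in filled:
            float(v)  # raises ValueError on anything non-numeric
    except ValueError:
        return "text"
    return "number"


def describe_table(csv_text):
    """Hypothetical helper: summarize a table's shape with no cell values."""
    reader = csv.DictReader(io.StringIO(csv_text))
    rows = list(reader)
    lines = [f"rows: {len(rows)}"]
    for name in reader.fieldnames:
        values = [row[name] for row in rows]
        missing = values.count("")
        lines.append(f"{name}: {infer_type(values)}, {missing} missing")
    return "\n".join(lines)


# Invented example data, for illustration only.
EXAMPLE = "patient_id,age,outcome\nP01,54,remission\nP02,,relapse\n"

summary = describe_table(EXAMPLE)
print(summary)
# rows: 2
# patient_id: text, 0 missing
# age: number, 1 missing
# outcome: text, 0 missing
```

You would paste the summary into the chat and keep the file on your own machine. Column names and counts can be revealing too, so read the summary against your rules before you share it.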

Give AI the context and goals it needs

AIs tend to give generic answers unless they have context about your work. This section shows you what an AI needs to know to be helpful, and how to make that context persist between sessions. By the end of this section you will have an AI that already knows your research, your methods and your goals, plus five experiments to try with it.

  • Lesson 10: Give Claude persistent context (7 min)

    In this exercise you will give Claude an instruction, then see whether it carries over to a new chat. You will also practice “feeling around” the edge of Claude’s capabilities: you try something, see where it stops working, and ask Claude why. This is a helpful skill to build, because capabilities change all the time.

    Try it in Claude

    First, on your own

    Suppose you wanted every answer from Claude, in every chat from now on, to come as a table. What steps would you follow to ensure Claude always answers in table form?

    1. Open your course chat.

    Copy and paste this prompt:

    From now on, any answer you give me should be in the form of a table.

    Then ask a question:

    I am experimenting with ways to work in a more AI-fluent way. What makes a good first experiment?

    2. You should get a table.

    Before you go on

    Next, you will start a brand-new chat and ask the same question. Will the answer be a table? Say why.

    3. Now start a new chat. Before you send your first message, turn memory off for this chat only, if it’s on. See how in the Help Center. You should see an empty chat, with none of your earlier messages in it.

    In the new, empty chat, ask the same question:

    I am experimenting with ways to work in a more AI-fluent way. What makes a good first experiment?

    4. Claude likely did not answer in the form of a table, so now you need to troubleshoot. When troubleshooting with AI, the best first step is simply to describe the problem and ask it to help you solve it.

    In the same chat:

    In a different chat, I asked you to answer all my questions in the form of a table, but you did not do that here. What would I have to do for you to answer all my questions as tables in the future? Give me a step-by-step guide.

    5. Claude probably told you to go to Settings and add this as a standing instruction. Follow those steps. If you get confused, ask Claude for help.

    6. Start another new chat. Before you send your first message, turn memory off for this chat only, if it’s on. See how in the Help Center. Again, you should see an empty chat.

    In the new, empty chat, ask the same question again:

    I am experimenting with ways to work in a more AI-fluent way. What makes a good first experiment?

    7. This time you should get a table. The table instruction was only an illustration, so go back to Settings and delete it now. If you need help, ask Claude.

    8. Go back to your course chat. It still holds the table instruction you typed there, so undo that too.

    In your course chat:

    You can stop answering in tables now. Answer in whatever form suits the question.

    Key takeaway

    As you work more with AI, you will build a system that gives it the information it needs to help you, so you are not starting from scratch in every conversation. Standing instructions are one way to do that.

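
The table exercise can be sketched as a toy model. It assumes memory is off and that a chat sees only two things: your standing instructions and its own messages. The `Settings` and `Chat` classes are hypothetical teaching aids, not a description of how Claude is built.

```python
from dataclasses import dataclass, field


@dataclass
class Settings:
    """Hypothetical: standing instructions shared by every chat."""
    instructions: list = field(default_factory=list)


@dataclass
class Chat:
    """Hypothetical: one conversation with its own message history."""
    settings: Settings
    messages: list = field(default_factory=list)

    def sees(self, text):
        # Assumption: with memory off, nothing from other chats is visible.
        return text in self.settings.instructions + self.messages


RULE = "Answer in the form of a table."
settings = Settings()

# Type the rule into the course chat: only that chat holds it.
course_chat = Chat(settings)
course_chat.messages.append(RULE)
in_course_chat = course_chat.sees(RULE)      # True
in_new_chat = Chat(settings).sees(RULE)      # False

# Save the rule as a standing instruction: a new chat now gets it.
settings.instructions.append(RULE)
after_saving = Chat(settings).sees(RULE)     # True

# Delete it from Settings: new chats lose it, the course chat keeps its copy.
settings.instructions.remove(RULE)
after_deleting = Chat(settings).sees(RULE)   # False
still_in_course = course_chat.sees(RULE)     # True

print(in_course_chat, in_new_chat, after_saving, after_deleting, still_in_course)
```

The last value suggests why the exercise has two cleanup steps: the rule lives in two separate places, and deleting one copy leaves the other alone.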

Build good habits for working with AI

How you work with an AI affects the result as much as what you ask for. These habits apply to any task and any AI tool, and they keep you in control of your work and your decisions. By the end of this section you will have seven habits that get you better results from any AI tool, while the thinking and the decisions stay yours.

Learn to work agentically

In a chat, you direct every step, so the AI saves you time only while you are there. This section shows you how to hand over a whole workflow, and how to know whether you can trust the result. By the end of this section you will have a tested skill that does part of your work the way you would, and an agent that reports on your field every week.
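
One way to test a handed-off workflow is to run it on a case where you already know the answer. The sketch below assumes you listed the relevant papers for a past week by hand, and compares the agent’s report with your list. The `audit` function and the paper IDs are hypothetical, and the course may use a different check.

```python
def audit(agent_ids, my_ids):
    """Hypothetical check: compare an agent's paper list with your own."""
    agent, mine = set(agent_ids), set(my_ids)
    if not mine:
        raise ValueError("Pick a week for which you listed at least one paper.")
    return {
        "missed": sorted(mine - agent),           # you listed it, the agent did not
        "extra": sorted(agent - mine),            # the agent listed it, you did not
        "recall": len(agent & mine) / len(mine),  # share of your list it found
    }


# Invented IDs, for illustration only.
my_list = ["paper-a", "paper-b", "paper-c", "paper-d"]
agent_report = ["paper-a", "paper-b", "paper-d", "paper-e"]

result = audit(agent_report, my_list)
print(result)
# {'missed': ['paper-c'], 'extra': ['paper-e'], 'recall': 0.75}
```

The two lists deserve separate reading. A missed paper may point to a gap in the agent’s instructions, while an extra one could be noise or a paper you overlooked.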

Find the edge of Claude’s evolving capabilities

AI capabilities are advancing rapidly. To be truly AI literate, you’ll need to stay adaptive, keep an experimental mindset, and learn to think bigger about what’s possible. By the end of this section you will have a first-hand sense of how far AI can go today, and a more ambitious version of one of your own ideas.

Set benchmarks for the progress that matters to you

New models come out often, and their public scores say little about your own work. This section gives you a repeatable way to measure whether AI is getting better at the tasks you care about, and to decide in advance what you will do when it is. By the end of this section you will have your own benchmark, so when a new model comes out you can tell in minutes whether it is better at your work.
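
A minimal sketch of a five-task benchmark with a decision rule fixed in advance might look like this. It assumes you run each task by hand on both models and grade it pass or fail. The task names, the grades, the `compare` function and the `MIN_GAIN` threshold are all placeholders, not results or course requirements.

```python
# Assumption: a rule you write down before testing any new model.
MIN_GAIN = 2  # hypothetical: newly passed tasks needed to switch


def compare(current, new, min_gain=MIN_GAIN):
    """Hypothetical helper: compare two {task: passed} grade sheets."""
    if current.keys() != new.keys():
        raise ValueError("Grade both models on the same tasks.")
    gained = [t for t in current if new[t] and not current[t]]
    lost = [t for t in current if current[t] and not new[t]]
    # Switch only on enough gains and no regressions.
    switch = len(gained) >= min_gain and not lost
    return {"gained": gained, "lost": lost, "switch": switch}


# Invented grades, for illustration only.
current_model = {"summarize": True, "plot": True, "debug": False,
                 "design": False, "critique": False}
new_model = {"summarize": True, "plot": True, "debug": True,
             "design": True, "critique": False}

verdict = compare(current_model, new_model)
print(verdict)
# {'gained': ['debug', 'design'], 'lost': [], 'switch': True}
```

Tracking gains and losses per task, rather than one total score, keeps a regression on a task you rely on from being hidden by improvements elsewhere.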