AI Fluency for Scientists (beta)

A structured program that teaches you how to approach your work in an AI-fluent way.

40 lessons · 3 hr · No completion badge

What you’ll learn

By the end of this course, you’ll be able to:

  • Get help analyzing sensitive data without sharing the data
  • Ask for answers you can check, with the code, assumptions and sources shown
  • Hand off a whole workflow, and test whether you can trust the result

Each lesson takes 2 to 7 minutes, and most of them are hands-on exercises in Claude.

What you will build

  • A workspace where Claude already knows your research, so you stop explaining it
  • An agent that finds the new papers in your field and reports to you every week
  • A five-task benchmark that shows whether a new model is better at your work

Who this course is for

Working scientists in the life sciences: bench, computational or clinical. No AI experience needed.

Lay the groundwork

Before you give an AI your work, plan how you will collaborate with it and decide what data you are comfortable sharing. By the end of this section you will understand the different ways to collaborate with an AI, and you will have your own rules for what to share.

Give AI the context and goals it needs

AIs tend to give generic answers unless they have context about your work. This section shows you what an AI needs to know to be helpful, and how to make that context persist between sessions. By the end of this section you will have an AI that already knows your research, your methods and your goals, plus five experiments to try with it.

  • Lesson 7: Give the AI the right context (5 min)

    Context is everything Claude reads before it replies: your message, the rest of the chat, and any files you attach. Unless memory is on, a new chat starts with nothing from your earlier chats.
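
    If it helps to see this written out, here is a toy sketch of that idea. It assumes a chat can be treated as a list of text items that are all read before each reply. The Chat class, its fields and the file contents are hypothetical; they illustrate the concept and do not describe how claude.ai is built.

```python
from dataclasses import dataclass, field


@dataclass
class Chat:
    """Hypothetical toy model of a chat. The model's replies are left out for brevity."""

    memory: list[str] = field(default_factory=list)   # empty unless memory is on
    files: list[str] = field(default_factory=list)    # attached files
    history: list[str] = field(default_factory=list)  # messages sent so far

    def send(self, message: str) -> list[str]:
        """Record the message and return everything read before the reply."""
        self.history.append(message)
        return self.memory + self.files + self.history


# One chat: the attachment and the earlier message are still in context.
first = Chat()
first.files.append("methods.txt: patient-derived organoids, live imaging")
first.send("I study why breast tumors stop responding to hormone therapy.")
same_chat_context = first.send("Which papers should I read?")

# A new chat with memory off: only the new message is in context.
second = Chat()
new_chat_context = second.send("Which papers should I read?")

print(len(same_chat_context))  # 3
print(len(new_chat_context))   # 1
```

    The question is identical in both chats, but only the first one carries anything about your research.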

    Giving AI the right context is a key AI fluency skill. In this exercise you will ask Claude the same question with different context, to see how that changes the output.

    Try it in Claude

    Let’s start with a literature review, to see how other scientists are using AI. Context about your work helps Claude pick out the sources that matter to you.

    1. Open claude.ai in two browser tabs. You’re going to ask the same question in each tab, but in the second one you’ll give more context. Then you’ll compare the two answers.

    In the first tab, paste this prompt and send it:

    Search for credible sources that show how people have used AI to transform how they work.

    Give me a table: what they did, what evidence there is that it worked, and a link.

    In the second tab, paste this prompt and fill in the blanks. Read the three examples below before you send it:

    I'm a [your role] and my work focuses on [your research area]. Search for credible sources that show how people have used AI to transform how they work. I want peer-reviewed studies and reports from serious institutions, not blog posts or marketing.

    Give me a table: what they did, what evidence there is that it worked, and a link.

    How much context is the right amount?

    In general, give the AI the least context it needs to do the task well. This takes judgment, and you will get better at it with practice.

    Here are three ways a scientist might fill in the blanks above.

    • Not enough: “I'm a biologist and my work focuses on cancer.”

      “Cancer” could mean screening, drug discovery or bench research. Claude can’t tell which, so it may not surface the most helpful information.

    • Just right: “I'm a postdoc in an academic lab and my work focuses on why breast tumors stop responding to hormone therapy, using patient-derived organoids and live imaging.”

      This gives the question, the model system and the method. Claude can judge what is relevant, and it can still find something this person wouldn’t have searched for.

    • Too much: “I'm a third-year postdoc in an academic lab and my work focuses on why ER-positive breast tumors stop responding to tamoxifen, using 12 patient-derived organoid lines imaged every 6 hours on a spinning-disk confocal and segmented in CellProfiler, which is slow, so I think deep-learning segmentation is where AI would help most.”

      More information can bias Claude. It gives weight to every detail you include, so the results can get too narrow.

    1. Send the second prompt. When both tabs have finished, put them side by side to compare the two answers.
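
    If you want to repeat this comparison with other wordings, the two prompts can be built from shared parts. This is a minimal sketch: the sentences come from the prompts above, while build_prompt and its parameters are hypothetical names. It only produces text for you to paste into each tab.

```python
from typing import Optional

SEARCH = ("Search for credible sources that show how people have used AI "
          "to transform how they work.")
SOURCES = ("I want peer-reviewed studies and reports from serious institutions, "
           "not blog posts or marketing.")
TABLE = ("Give me a table: what they did, what evidence there is that it worked, "
         "and a link.")


def build_prompt(role: Optional[str] = None, area: Optional[str] = None,
                 strict_sources: bool = False) -> str:
    """Hypothetical helper: join the optional pieces around the fixed request."""
    parts = []
    if role and area:  # add the context sentence only when both blanks are filled
        parts.append(f"I'm a {role} and my work focuses on {area}.")
    parts.append(SEARCH)
    if strict_sources:  # add the sentence that asks for peer-reviewed sources
        parts.append(SOURCES)
    return " ".join(parts) + "\n\n" + TABLE


# First tab: no context.
tab_1 = build_prompt()

# Second tab: the "just right" example from the lesson.
tab_2 = build_prompt(
    role="postdoc in an academic lab",
    area=("why breast tumors stop responding to hormone therapy, "
          "using patient-derived organoids and live imaging"),
    strict_sources=True,
)

print(tab_1)
print(tab_2)
```

    The second prompt adds two things: who you are, and which sources you accept. Switching them on one at a time can show which one changed the answer.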

    Key takeaway

    Claude reads all the context you provide before it replies. This includes the entire conversation and anything you attach to the chat. Give it enough to judge what is relevant to your work, and not so much that you bias the answer.

Build good habits for working with AI

How you work with an AI affects the result as much as what you ask for. The habits in this section apply to any task and any AI tool. By the end of this section you will have seven habits that get you better results, while the thinking and the decisions stay yours.

Learn to work agentically

In a chat, you direct every step, so the AI saves you time only while you are there. This section shows you how to hand over a whole workflow, and how to know whether you can trust the result. By the end of this section you will have a tested skill that does part of your work the way you would, and an agent that reports on your field every week.

Find the edge of Claude’s evolving capabilities

AI capabilities are advancing rapidly. To stay AI fluent, you’ll need to adapt, keep an experimental mindset, and learn to think bigger about what’s possible. By the end of this section you will have a first-hand sense of how far AI can go today, and a more ambitious version of one of your own ideas.

Set benchmarks for the progress that matters to you

New models come out often, and their public scores say little about your own work. This section gives you a repeatable way to measure whether AI is getting better at the tasks you care about, and to decide in advance what you will do when it is. By the end of this section you will have your own benchmark, so when a new model comes out you can tell in minutes whether it is better at your work.
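
One possible shape for such a benchmark is sketched below: a fixed set of five tasks, a score, and a decision rule written down before you run anything. The tasks, exact-match scoring, the MIN_GAIN threshold and the two stub models with canned answers are all assumptions for illustration. They are not the course’s benchmark and not results from any real model.

```python
from typing import Callable

Model = Callable[[str], str]  # takes a prompt, returns an answer

# Hypothetical placeholder tasks as (prompt, expected answer) pairs.
TASKS = [
    ("How many microliters are in 2.5 mL? Number only.", "2500"),
    ("Reverse complement of the DNA sequence ATGC? Sequence only.", "GCAT"),
    ("How many wells are in an 8 by 12 plate? Number only.", "96"),
    ("Concentration in mM after a 1-in-10 dilution of 50 mM? Number only.", "5"),
    ("Three-letter amino acid code for the codon AUG?", "Met"),
]

# Assumption: decided in advance, switch only if the new model gains 2 or more tasks.
MIN_GAIN = 2


def score(model: Model) -> int:
    """Count the tasks where the answer exactly matches the expected one."""
    return sum(model(prompt).strip() == expected for prompt, expected in TASKS)


def should_switch(old: Model, new: Model) -> bool:
    """Apply the rule that was fixed before running the benchmark."""
    return score(new) - score(old) >= MIN_GAIN


def stub(answers: list[str]) -> Model:
    """Stand-in for a real model: returns canned answers in task order."""
    canned = dict(zip((prompt for prompt, _ in TASKS), answers))
    return lambda prompt: canned[prompt]


# Made-up answers, used only to exercise the code.
old_model = stub(["2500", "TACG", "96", "0.5", "Met"])
new_model = stub(["2500", "GCAT", "96", "5", "Met"])

print(score(old_model), score(new_model))   # 3 5
print(should_switch(old_model, new_model))  # True
```

Your own tasks would likely be harder and may need a rubric instead of an exact match. With only five tasks, running each one several times is probably wise before you act on a difference.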