AI Fluency for Scientists (beta)

A structured program that teaches you how to approach your work in an AI-fluent way.

40 lessons · 3 hr · No completion badge

What you’ll learn

By the end of this course, you’ll be able to:

  • Get help analyzing sensitive data without sharing the data
  • Ask for answers you can check, with the code, assumptions and sources shown
  • Hand off a whole workflow, and test whether you can trust the result

Each lesson takes 2 to 7 minutes, and most of them are hands-on exercises in Claude.

What you will build

  • A workspace where Claude already knows your research, so you stop explaining it
  • An agent that finds the new papers in your field and reports to you every week
  • A five-task benchmark that shows whether a new model is better at your work

Who this course is for

Working scientists in the life sciences: bench, computational or clinical. No AI experience needed.

Lay the groundwork

Before you give an AI your work, plan how you will collaborate with it and decide what data you are comfortable sharing. By the end of this section you will understand the different ways to collaborate with AI, and you will have rules for what you share.
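
One possible sharing rule is to describe a dataset to the AI without handing over its values. Here is a minimal sketch, assuming your data is a CSV file with a header row and that column names and missing-value counts are safe to share under your own rules. The function names and the two sample rows are hypothetical, not part of the course.

```python
import csv
import io


def is_number(text):
    """Return True if the text can be read as a number."""
    try:
        float(text)
        return True
    except ValueError:
        return False


def describe_table(handle):
    """Hypothetical helper: report each column's type and missing count, but no values."""
    reader = csv.DictReader(handle)
    rows = list(reader)
    summary = {}
    for column in reader.fieldnames:
        # Empty cells count as missing.
        filled = [row[column] for row in rows if row[column]]
        numeric = bool(filled) and all(is_number(value) for value in filled)
        summary[column] = {
            "type": "numeric" if numeric else "text",
            "missing": len(rows) - len(filled),
        }
    return summary


# Made-up rows standing in for a real file opened with open(path, newline="").
sample = io.StringIO("sample_id,dose_mg\nA1,5\nA2,\n")
summary = describe_table(sample)
print(summary)
```

You could paste the summary into a chat, ask for analysis code, and run that code on your own machine. Read the summary first, because column names can be sensitive too.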

Give AI the context and goals it needs

AIs tend to give generic answers unless they have context about your work. This section shows you what an AI needs to know to be helpful, and how to make that context persist between sessions. By the end of this section you will have an AI that already knows your research, your methods and your goals, plus five experiments to try with it.

  • Lesson 11: Learn how Claude’s memory works (3 min)

    Memory is context that persists from one chat to the next. If memory is turned on, Claude takes notes on what you tell it and brings those notes into later chats. Memory is on by default on personal plans. On paid plans, Claude can also search your past chats.

    What sets memory apart is who decides what to keep. With memory, Claude decides what is worth keeping. The alternative is to manage your context yourself, in a folder of files that Claude can open.

    In this exercise you will find out what Claude remembers about you, read and correct it, and decide how you want to manage your context.

    Try it in Claude

    1. Go to your course chat. Ask Claude what it remembers.

    What do you know about me that I didn't tell you in this conversation? List everything. For each item, tell me where it comes from: your memory, my standing instructions, or somewhere else. If your memory is turned off, tell me that.

    2. Read the memory yourself. Open Settings and find the memory section. You can read and edit what is there. If you can’t find it, ask Claude where it is. If memory is off, or your institution has turned it off, skip to step 3.

    3. Ask Claude to compare the two ways of managing context.

    In the same chat:

    Make me an HTML diagram that compares two ways to keep context from one chat to the next: your memory, and a folder of files that you have access to and can edit for me.

    4. Decide how you want to manage your context. There is no right answer, and you can change your mind later.
    • Memory takes no effort, and it fills in as you work. But Claude chooses what goes in, so you need to read it from time to time.
    • A folder of files holds exactly what you put there, and you can share it or take it to another tool. But you have to keep it up to date.
    • Both also works: memory for how you like to work, and files for the details of each project.

    Key takeaway

    Memory is persistent context, and Claude decides what goes into it. You can manage your context that way, or manage it yourself in files that Claude can open.
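
If you choose a folder of files, the work that falls to you is setting it up and keeping it current. Here is a minimal sketch of both jobs, assuming plain Markdown files and a 30-day limit before a file needs another look. The file names, function names and limit are hypothetical choices, not something Claude requires.

```python
import tempfile
import time
from pathlib import Path

# Hypothetical file names and headings; use whatever fits your work.
STARTER_FILES = {
    "preferences.md": "# How I like to work\n",
    "project.md": "# Project details\n",
}


def create_context_folder(folder):
    """Create any missing starter files and return their names. Existing files are kept."""
    folder = Path(folder)
    folder.mkdir(parents=True, exist_ok=True)
    created = []
    for name, text in STARTER_FILES.items():
        path = folder / name
        if not path.exists():
            path.write_text(text, encoding="utf-8")
            created.append(name)
    return created


def stale_files(folder, max_age_days=30, now=None):
    """List Markdown files not modified within max_age_days (30 is an assumed default)."""
    now = time.time() if now is None else now
    cutoff = now - max_age_days * 24 * 60 * 60
    return sorted(p.name for p in Path(folder).glob("*.md") if p.stat().st_mtime < cutoff)


# Try it in a throwaway folder; point it at a real path to keep the files.
with tempfile.TemporaryDirectory() as demo:
    print("Created:", create_context_folder(demo))
    print("Needs review:", stale_files(demo))
```

Because existing files are never overwritten, you can rerun the setup without losing your notes.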

Build good habits for working with AI

How you work with an AI affects the result as much as what you ask for. These habits apply to any task and any AI tool, and they keep you in control of your work and your decisions. By the end of this section you will have seven habits that get you better results from any AI tool, while the thinking and the decisions stay yours.

Learn to work agentically

In a chat, you direct every step, so the AI saves you time only while you are there. This section shows you how to hand over a whole workflow, and how to know whether you can trust the result. By the end of this section you will have a tested skill that does part of your work the way you would, and an agent that reports on your field every week.

Find the edge of Claude’s evolving capabilities

AI capabilities are advancing rapidly. To stay AI-fluent, you’ll need to keep adapting, keep an experimental mindset, and learn to think bigger about what’s possible. By the end of this section you will have a first-hand sense of how far AI can go today, and a more ambitious version of one of your own ideas.

Set benchmarks for the progress that matters to you

New models come out often, and their public scores say little about your own work. This section gives you a repeatable way to measure whether AI is getting better at the tasks you care about, and to decide in advance what you will do when it is. By the end of this section you will have your own benchmark, so when a new model comes out you can tell in minutes whether it is better at your work.
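
Deciding in advance can be as simple as writing down a rule before you see the scores. Here is a minimal sketch, assuming five tasks that you score by hand from 0 (fail) to 2 (full pass), and a rule that you switch only if the total rises by at least 2 points with no task getting worse. The scale, the rule, the names and the scores are all hypothetical placeholders, not results or the course’s own method.

```python
def compare_models(current, candidate, min_gain=2):
    """Hypothetical rule: switch if the total gain reaches min_gain and no task drops."""
    if current.keys() != candidate.keys():
        raise ValueError("Both models must be scored on the same tasks.")
    gain = sum(candidate.values()) - sum(current.values())
    worse = [task for task in current if candidate[task] < current[task]]
    return {"gain": gain, "worse": worse, "switch": gain >= min_gain and not worse}


# Placeholder scores on an assumed 0 to 2 scale; replace them with your own.
current = {"task_1": 1, "task_2": 0, "task_3": 2, "task_4": 1, "task_5": 0}
candidate = {"task_1": 2, "task_2": 1, "task_3": 2, "task_4": 1, "task_5": 1}

result = compare_models(current, candidate)
print(result)  # {'gain': 3, 'worse': [], 'switch': True}
```

Checking each task as well as the total matters, because a higher total can hide a drop on the task you care about most.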