AI Fluency for Scientists (beta)

A structured program that teaches you how to approach your work in an AI-fluent way.

40 lessons · 3 hr · No completion badge

What you’ll learn

By the end of this course, you’ll be able to:

  • Get help analyzing sensitive data without sharing the data
  • Ask for answers you can check, with the code, assumptions and sources shown
  • Hand off a whole workflow, and test whether you can trust the result

Each lesson takes 2 to 7 minutes, and most of them are hands-on exercises in Claude.

What you will build

  • A workspace where Claude already knows your research, so you no longer have to re-explain it
  • An agent that finds the new papers in your field and reports to you every week
  • A five-task benchmark that shows whether a new model is better at your work

Who this course is for

Working scientists in the life sciences: bench, computational or clinical. No AI experience needed.

Lay the groundwork

Before you give an AI your work, plan how you will collaborate with it and decide what data you are comfortable sharing. By the end of this section you will understand the different ways to collaborate with AI, and you will have your own rules for what to share.

Give AI the context and goals it needs

AIs tend to give generic answers unless they have context about your work. This section shows you what an AI needs to know to be helpful, and how to make that context persist between sessions. By the end of this section you will have an AI that already knows your research, your methods and your goals, plus five experiments to try with it.

Build good habits for working with AI

How you work with an AI affects the result as much as what you ask for. These habits apply to any task and any AI tool, and they keep you in control of your work and your decisions. By the end of this section you will have seven habits that get you better results from any AI tool, while the thinking and the decisions stay yours.

Learn to work agentically

In a chat, you direct every step, so the AI saves you time only while you are there. This section shows you how to hand over a whole workflow, and how to know whether you can trust the result. By the end of this section you will have a tested skill that does part of your work the way you would, and an agent that reports on your field every week.

Find the edge of Claude's evolving capabilities

AI capabilities are advancing rapidly. To stay AI-fluent, you will need to keep adapting, keep experimenting, and think bigger about what is possible. By the end of this section you will have a first-hand sense of how far AI can go today, and a more ambitious version of one of your own ideas.

Set benchmarks for the progress that matters to you

New models come out often, and their public scores say little about your own work. This section gives you a repeatable way to measure whether AI is getting better at the tasks you care about, and to decide in advance what you will do when it is. By the end of this section you will have your own benchmark, so when a new model comes out you can tell in minutes whether it is better at your work.
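
One way to picture "deciding in advance" is to write the rule down before you test anything. Here is a minimal sketch, assuming you mark each of five tasks pass or fail by hand. The task names, the results, the function `compare` and the switching rule are all hypothetical; your own rule may look different.

```python
# Hypothetical rule, fixed before testing: switch only if the new model
# passes at least MIN_GAIN extra tasks and loses none it used to pass.
MIN_GAIN = 1


def compare(current, candidate, min_gain=MIN_GAIN):
    """Return (gained, lost, switch) for two {task: passed} dictionaries."""
    if current.keys() != candidate.keys():
        raise ValueError("Both models must be run on the same tasks")
    gained = sorted(t for t in current if candidate[t] and not current[t])
    lost = sorted(t for t in current if current[t] and not candidate[t])
    switch = len(gained) >= min_gain and not lost
    return gained, lost, switch


# Made-up results, for illustration only.
current_model = {"primers": True, "stats": False, "figure": True,
                 "protocol": False, "summary": True}
new_model = {"primers": True, "stats": True, "figure": True,
             "protocol": False, "summary": True}

print(compare(current_model, new_model))  # (['stats'], [], True)
```

With five tasks, each one is worth 20 percentage points, so it helps to see which tasks changed and not only the total.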

  • Lesson 36: Learn what a benchmark is (3 min)

    A benchmark is a standard test for AI models. Every model gets the same test, so their scores can be compared. It has three parts:

    • Tasks. A fixed set of questions or problems.
    • Answers. The correct result for each task, decided in advance.
    • A score. The percentage of tasks the model gets right.

    A score tells you only about what the benchmark tests. In this lesson you will see what four science benchmarks test, then find the one closest to your work.
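
The three parts fit in a few lines of code. This is a minimal sketch, assuming short answers that can be graded by exact match. The four questions, the model replies and the function `score` are hypothetical and do not come from any published benchmark.

```python
# Tasks and answers: a fixed list, written down in advance (hypothetical).
BENCHMARK = [
    ("How many nucleotides are in a codon?", "3"),
    ("Which amino acid does AUG encode?", "methionine"),
    ("What is the reverse complement of ATGC?", "GCAT"),
    ("Which base pairs with adenine in RNA?", "uracil"),
]


def score(benchmark, replies):
    """Return the percentage of replies that match the expected answer."""
    if len(replies) != len(benchmark):
        raise ValueError("Need exactly one reply per task")
    correct = sum(
        # Ignore case and surrounding spaces when comparing.
        reply.strip().lower() == answer.lower()
        for (_, answer), reply in zip(benchmark, replies)
    )
    return 100 * correct / len(benchmark)


# Made-up replies: the third is the complement, but it was not reversed.
replies = ["3", "Methionine", "TACG", "uracil"]
print(score(BENCHMARK, replies))  # 75.0
```

A 75% here says something about recall of basic molecular biology, and nothing about whether the model can analyze your data.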

    Read, then try it in Claude

    Four science benchmarks

    Each one tests something different.

    | Benchmark | What it tests                   | What the model has to do |
    |-----------|---------------------------------|--------------------------|
    | GPQA      | Expert knowledge                | Answer 448 multiple-choice questions in biology, physics and chemistry. PhD-level experts scored 65% in their own field. |
    | LAB-Bench | Everyday biology research tasks | Answer over 2,400 multiple-choice questions that require reading papers and figures, looking things up in databases, and working with DNA and protein sequences. |
    | SciCode   | Writing research code           | Write code to solve 80 research problems from 16 fields. The code is run against tests that scientists wrote. |
    | BixBench  | Analyzing data                  | Run over 50 real biology data analyses, and answer nearly 300 questions about the results. |

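
For a coding benchmark such as SciCode, the "answer" is a set of tests the code has to pass. The sketch below shows the general idea only and is not SciCode's own grading code. The GC-content task, the tests, the two model solutions and the function `passes_all` are all hypothetical.

```python
import math

# Hypothetical tests a scientist wrote in advance: (input, expected output).
TESTS = [("GGCC", 1.0), ("ATAT", 0.0), ("ATGC", 0.5), ("atgc", 0.5)]


def solution_a(seq):
    """Made-up model solution: counts uppercase G and C only."""
    return (seq.count("G") + seq.count("C")) / len(seq)


def solution_b(seq):
    """Made-up model solution: converts to uppercase first."""
    seq = seq.upper()
    return (seq.count("G") + seq.count("C")) / len(seq)


def passes_all(solution, tests):
    """Return True only if the solution passes every test."""
    for given, expected in tests:
        try:
            if not math.isclose(solution(given), expected, abs_tol=1e-9):
                return False
        except Exception:
            # A crash counts as a failed test.
            return False
    return True


print(passes_all(solution_a, TESTS))  # False
print(passes_all(solution_b, TESTS))  # True
```

The first solution looks reasonable but fails on lowercase input, and only a test that uses lowercase input can catch that.
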
    1. Go to your course chat. Ask Claude which benchmark is closest to your work.

    Which public AI benchmark is closest to my work? Give me the link. Tell me what it tests, describe one task without copying it, and list the parts of my work that it does not test.

    Key takeaway

    A benchmark is a standard test: the same tasks, answers decided in advance, and one score. Before you trust a score, find out what the benchmark tests.