AI Fluency for Scientists (beta)

A structured program that teaches you how to approach your work in an AI-fluent way.

40 lessons · 3 hr · No completion badge

What you’ll learn

By the end of this course, you’ll be able to:

  • Get help analyzing sensitive data without sharing the data
  • Ask for answers you can check, with the code, assumptions and sources shown
  • Hand off a whole workflow, and test whether you can trust the result

Each lesson takes 2 to 7 minutes, and most of them are hands-on exercises in Claude.

What you will build

  • A workspace where Claude already knows your research, so you stop explaining it
  • An agent that finds the new papers in your field and reports to you every week
  • A five-task benchmark that shows whether a new model is better at your work

Who this course is for

Working scientists in the life sciences: bench, computational or clinical. No AI experience needed.

Lay the groundwork

Before you give an AI your work, plan how you will collaborate with it and decide what data you are comfortable sharing. By the end of this section you will understand different approaches to collaborating with AI, and you will have rules for what you share.

Give AI the context and goals it needs

AIs tend to give generic answers unless they have context about your work. This section shows you what an AI needs to know to be helpful, and how to make that context persist between sessions. By the end of this section you will have an AI that already knows your research, your methods and your goals, plus five experiments to try with it.

Build good habits for working with AI

How you work with an AI affects the result as much as what you ask for. These habits apply to any task and any AI tool, and they keep you in control of your work and your decisions. By the end of this section you will have seven habits that get you better results from any AI tool, while the thinking and the decisions stay yours.

Learn to work agentically

In a chat, you direct every step, so the AI saves you time only while you are there. This section shows you how to hand over a whole workflow, and how to know whether you can trust the result. By the end of this section you will have a tested skill that does part of your work the way you would, and an agent that reports on your field every week.

  • Lesson 23: Learn what a skill is (5 min)

    A skill is a folder of written instructions that Claude can follow. Claude reads the full instructions only when a job calls for them. This solves a practical problem. If you reuse a long prompt, such as a funding search, you have to find it and paste it every time. You could add it to your instructions in Settings, but those go into every chat, whether or not that chat needs them. A skill avoids both problems: you save it once, and Claude opens it only when it is relevant.
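
    The difference between Settings and a skill can be sketched in a few lines of Python. This is a toy model, not how Claude is built. It assumes that each skill's short name and description are always visible, and it uses a simple keyword match as a stand-in for Claude's own judgment about when a job calls for a skill. The two skills, the trigger field and the build_context function are made up for illustration.

```python
# Hypothetical skills: every name, description, trigger and instruction is made up.
SKILLS = [
    {
        "name": "funding-search",
        "description": "Use this when I ask you to look for funding.",
        "trigger": "funding",
        "instructions": "Search for open grants in my field. List each deadline.",
    },
    {
        "name": "dog-description",
        "description": "Use this when I ask you to describe a dog.",
        "trigger": "dog",
        "instructions": "Start every word with the letter A.",
    },
]


def build_context(request, settings, skills):
    """Return the text a chat would include for one request (toy model)."""
    # Instructions from Settings go into every chat, needed or not.
    parts = [settings]
    # Assumption: each skill's name and description are always visible.
    parts += [f"{s['name']}: {s['description']}" for s in skills]
    # Full instructions are added only when the request matches.
    # Assumption: a keyword match stands in for Claude's own judgment.
    parts += [s["instructions"] for s in skills if s["trigger"] in request.lower()]
    return "\n".join(parts)


print(build_context("Describe a dog.", "Answer briefly.", SKILLS))
```

    In this sketch the dog request pulls in the dog instructions, while the funding-search instructions stay out of the chat until a request mentions funding.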

    In this exercise you will make a simple skill. To make it easy to test, it has one rule: any time you ask Claude for a description of a dog, every word starts with the letter A. You will read the instructions Claude writes, trim them, look at the parts of the skill, and then test it.

    Try it in Claude

    1. Go to your course chat and ask Claude to make the skill. If Claude saves the skill right away, that is fine. The next steps will change it.

    I want you to make a skill where every time I ask you to describe a dog, you write a description where every word starts with the letter A.

    2. Ask to see the instructions Claude wrote. A skill’s instructions are a plain text file, written in a simple format called Markdown.

    In the same chat:

    Show me the markdown instructions you wrote as they would appear if I opened the file. My goal is to understand the anatomy of a skill.

    3. Give Claude feedback about how to improve the skill.

    In the same chat:

    Is all of this really necessary? What if we only kept the first rule and nothing else?

    4. Ask for a diagram of the skill’s parts.

    In the same chat:

    Now create a diagram to show me all the components of this skill: what each component is and does, and what it actually looks like.

    5. Ask Claude to create the skill. If it already saved one in step 1, it should replace that one with the shorter version. If Claude can’t save skills for you, ask it for a step-by-step guide.

    In the same chat:

    Great, create the skill.

    6. Start a new chat, so that Claude can’t see this conversation and only the skill carries over. If memory is on, turn it off for this chat only before you send your first message. See how in the Help Center. You should see an empty chat. If the skill works, every word of Claude’s description will start with the letter A.

    In the new chat:

    Describe a dog.
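
    You can check the reply by eye, but a one-rule skill is also easy to check with code. Here is a minimal sketch, assuming the reply is unaccented English and that the two halves of a hyphenated word count as separate words. The function name and the sample replies are made up, not real Claude output.

```python
import re


def words_breaking_rule(reply, letter="a"):
    """Return the words in reply that do not start with the given letter."""
    # Assumption: a word is a run of unaccented letters, optionally joined by an
    # apostrophe. A hyphen splits a word in two.
    words = re.findall(r"[A-Za-z]+(?:['\u2019][A-Za-z]+)*", reply)
    return [w for w in words if not w.lower().startswith(letter.lower())]


# Hypothetical replies, written by hand for illustration.
print(words_breaking_rule("An alert, affectionate animal, always active."))  # []
print(words_breaking_rule("A loyal, affectionate animal."))  # ['loyal']
```

    Paste Claude's description in place of a sample reply. An empty list means the rule held; anything else shows you which words broke it.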

    The figure below takes a whole skill apart: a folder with a name and, inside it, a file of written instructions. Its three example skills are everyday ones, made up to show the idea; the day-planner skill is written out in full.

    What is inside a skill?

    A skill is an ordinary folder with a text file of instructions inside. The file tells the AI how you want the job done, in plain English. It is written in Markdown, which is ordinary text with a few symbols: # for a heading, - for a list item. The lines at the top say what the skill is called and when to use it.

    Look inside three skills

    You type “Plan my day.” The AI opens day-planner/SKILL.md and follows it.

    ```markdown
    ---
    name: day-planner
    description: Use this when I ask you to plan my day.
    ---

    # Day planner

    ## Steps

    - Check my email for anything I need to do.
    - Check my calendar for anything I need to do.
    - Make one plan for the day, with a time for each thing.

    ## Keep in mind

    - Put anything due today first.
    - Say where each thing came from: email or calendar.
    - Keep noon to 1:00 free for lunch.
    - Don't reply to any email or change my calendar. Only make the plan.
    ```

    Read the files: every line is something you could have typed yourself.
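
    The same layout fits the dog skill from the exercise. The sketch below writes one possible version into an ordinary folder, reads it back, and separates the lines at the top from the instructions. The name dog-description, the wording of the file and the split_skill function are assumptions; the file Claude writes for you will probably differ. The parser assumes simple "key: value" lines between the two --- markers, as in the day-planner file.

```python
import tempfile
from pathlib import Path

# Hypothetical trimmed version of the dog skill; Claude's wording may differ.
SKILL_TEXT = """---
name: dog-description
description: Use this when I ask you to describe a dog.
---

# Dog description

- Start every word of the description with the letter A.
"""


def split_skill(text):
    """Split a SKILL.md file into its top lines (a dict) and its instructions."""
    # Assumption: the file opens with ---, and the next --- closes the top lines.
    _, header, body = text.split("---", 2)
    fields = {}
    for line in header.strip().splitlines():
        key, value = line.split(":", 1)  # split at the first colon only
        fields[key.strip()] = value.strip()
    return fields, body.strip()


# A skill is just a named folder with a text file inside.
with tempfile.TemporaryDirectory() as root:
    folder = Path(root) / "dog-description"
    folder.mkdir()
    skill_file = folder / "SKILL.md"
    skill_file.write_text(SKILL_TEXT, encoding="utf-8")
    fields, body = split_skill(skill_file.read_text(encoding="utf-8"))

print(fields["name"])  # dog-description
print(fields["description"])  # Use this when I ask you to describe a dog.
print(body)
```

    The two parts match the two jobs of the file: the top lines say what the skill is called and when to use it, and the rest says how to do the job.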

    Key takeaway

    A skill is a set of written instructions that Claude opens when a job calls for it. You can read it, question it and trim it. Keep only what a colleague would need to do the job.

Find the edge of Claude's evolving capabilities

AI capabilities are advancing rapidly. To stay AI-fluent, you’ll need to keep adapting, keep an experimental mindset, and learn to think bigger about what’s possible. By the end of this section you will have a first-hand sense of how far AI can go today, and a more ambitious version of one of your own ideas.

Set benchmarks for the progress that matters to you

New models come out often, and their public scores say little about your own work. This section gives you a repeatable way to measure whether AI is getting better at the tasks you care about, and to decide in advance what you will do when it is. By the end of this section you will have your own benchmark, so when a new model comes out you can tell in minutes whether it is better at your work.