AI Fluency for Scientists (beta)

A structured program that teaches you how to work fluently with AI.

40 lessons · 3 hr · No completion badge

What you’ll learn

By the end of this course, you’ll be able to:
  • Get help analyzing sensitive data without sharing the data
  • Ask for answers you can check, with the code, assumptions and sources shown
  • Hand off a whole workflow, and test whether you can trust the result

Each lesson takes 2 to 7 minutes, and most of them are hands-on exercises in Claude.

What you will build

  • A workspace where Claude already knows your research, so you can stop re-explaining it
  • An agent that finds the new papers in your field and reports to you every week
  • A five-task benchmark that shows whether a new model is better at your work

Who this course is for

Working scientists in the life sciences: bench, computational or clinical. No AI experience needed.

Lay the groundwork

Before you give an AI your work, decide how you will collaborate with it and what data you are comfortable sharing. By the end of this section you will understand the different ways to collaborate with AI, and you will have your own rules for what to share.
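One possible rule is to share the shape of a dataset but never its values. Here is a minimal sketch of that idea, assuming a well-formed CSV file with a header row. The function names, column names and rows are all hypothetical, and this is an illustration rather than a de-identification tool.

```python
import csv
import io


def infer_type(values):
    """Label a column as numeric, text or empty, ignoring blank cells."""
    filled = [v for v in values if v.strip()]
    if not filled:
        return "empty"
    try:
        for v in filled:
            float(v)
    except ValueError:
        return "text"
    return "numeric"


def describe_csv(text):
    """Hypothetical helper: report structure only, with no cell values."""
    reader = csv.DictReader(io.StringIO(text))
    rows = list(reader)
    columns = {}
    for name in reader.fieldnames or []:
        values = [row[name] for row in rows]
        columns[name] = {
            "type": infer_type(values),
            "missing": sum(not v.strip() for v in values),
        }
    return {"n_rows": len(rows), "columns": columns}


# Made-up rows standing in for a sensitive file that stays on your machine.
example = "sample_id,age,response\nS01,54,yes\nS02,,no\nS03,61,yes\n"
summary = describe_csv(example)
print(summary)
```

You could paste a summary like this into a chat, ask for analysis code, and run that code yourself on the real file. Column names and small counts can still be sensitive, so read the summary before you share it.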

Give AI the context and goals it needs

AIs tend to give generic answers unless they have context about your work. This section shows you what an AI needs to know to be helpful, and how to make that context persist between sessions. By the end of this section you will have an AI that already knows your research, your methods and your goals, plus five experiments to try with it.
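The idea behind persistent context can be sketched in a few lines: write your background down once, then attach it to every new question. This sketch assumes a plain JSON file with one field each for research, methods and goals. The file name, function names and values are hypothetical, and it is not a description of how Claude stores context.

```python
import json
import tempfile
from pathlib import Path


def save_context(path, context):
    """Hypothetical helper: write the background once so it outlives a session."""
    Path(path).write_text(json.dumps(context, indent=2), encoding="utf-8")


def build_prompt(path, question):
    """Hypothetical helper: put the saved background ahead of a new question."""
    context = json.loads(Path(path).read_text(encoding="utf-8"))
    lines = [f"{field.capitalize()}: {value}" for field, value in context.items()]
    return "\n".join(lines + ["", f"Question: {question}"])


# A temporary folder keeps the example tidy; in practice you would keep the file.
with tempfile.TemporaryDirectory() as folder:
    context_file = Path(folder) / "context.json"  # assumed file name
    save_context(context_file, {
        "research": "placeholder: what you study",
        "methods": "placeholder: the techniques you use",
        "goals": "placeholder: what you want to achieve",
    })
    prompt = build_prompt(context_file, "What should I try next?")

print(prompt)
```

Because the background lives in one place, updating it once changes every later prompt.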

Build good habits for working with AI

How you work with an AI affects the result as much as what you ask for. These habits apply to any task and any AI tool, and they keep you in control of your work and your decisions. By the end of this section you will have seven habits that get you better results from any AI tool, while the thinking and the decisions stay yours.

Learn to work agentically

In a chat, you direct every step, so the AI saves you time only while you are there. This section shows you how to hand over a whole workflow, and how to know whether you can trust the result. By the end of this section you will have a tested skill that does part of your work the way you would, and an agent that reports on your field every week.

  • Lesson 29: Learn what an agent is (7 min)

    An agent is an AI that works toward a goal on its own. It takes a step, checks what came back, decides what to do next, and repeats until the job is done.
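That step, check, decide, repeat cycle can be written as a short loop. This is a minimal sketch with made-up search results: the function names, the three-item goal and the step limit are all assumptions, and a fixed rule stands in for the decision a model would make.

```python
def run_agent(decide, act, is_done, max_steps=10):
    """Repeat decide -> act -> check until the goal is met or options run out."""
    history = []
    for _ in range(max_steps):  # assumed safety limit so the loop always ends
        step = decide(history)
        if step is None:        # nothing left to try
            break
        history.append((step, act(step)))
        if is_done(history):    # check what came back against the goal
            break
    return history


# Hypothetical results standing in for real searches.
FAKE_RESULTS = {
    "news": ["item A"],
    "papers": ["item B", "item C"],
    "preprints": ["item D"],
}


def decide(history):
    """Stand-in for the model: pick the first source not yet searched."""
    searched = {step for step, _ in history}
    return next((s for s in FAKE_RESULTS if s not in searched), None)


def act(step):
    """Stand-in for a search tool: look up the made-up results."""
    return FAKE_RESULTS[step]


def is_done(history):
    """Assumed goal: at least three items collected."""
    return sum(len(found) for _, found in history) >= 3


history = run_agent(decide, act, is_done)
print([step for step, _ in history])  # ['news', 'papers']
```

Nobody tells the loop how many steps to take. It stops after two sources because the check shows the goal has been met.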

    In this exercise you will build an agent that sends you a weekly report on what is new in your field. You will do the work with Claude once, turn it into a skill, and then make it run on its own every Monday.

    Try it in Claude

    1. Go to your course chat and send this prompt:

    What are the most interesting things that have come out in the past week related to my line of work? Include news, new papers and preprints. Give me a link and a date for each one.

    2. Give Claude feedback on what it found. For example, “I already knew about these,” or “this one is outside my area.” Then ask what you are missing.

    In the same chat:

    What else might I not think to look up, but would be helpful for me to keep tabs on? Pull those in too.

    3. Ask for one idea. When you get it, tell Claude what would make it even more helpful.

    In the same chat:

    Based on all of this, give me one idea for something I might do differently in my work.

    4. Turn the work you just did into a skill. You can then trigger the report at any time. If Claude can’t save skills for you, ask it for a step-by-step guide.

    In the same chat:

    I would love to get a report like this every week. Set up a skill so that when I say “give me my weekly news report,” you do all of this again, with my feedback built in.

    5. Ask Claude to compare a skill with an agent. Notice which pieces the agent has that your skill does not.

    In the same chat:

    I want to turn this skill into an agent. First I want to understand the difference. Make me a visualization that compares the anatomy of this skill with the anatomy of an agent that has the same objective, so I can see what additional pieces would turn this into an agent.

    6. Make it run on its own. Talk it through with Claude until everything is set up. If your plan can’t schedule work, trigger the skill yourself each Monday.

    In the same chat:

    I want this to run every Monday at 9 a.m. We will need to figure out the best way for me to receive these news briefings. Give me your top three recommendations and what, if true, would make each recommendation the best one. Then go ahead and build the agent.

    7. Ask for a diagram of the workflow.

    In the same chat:

    Now make a diagram to help me understand the workflow that the agent will follow, broken down into granular steps, with an input and an output at every step.

    Key takeaway

    An agent is an AI that works toward a goal on its own. One way to build one is to do the work with Claude once, save it as a skill, and then give the skill a schedule.
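The skill-plus-schedule idea can be sketched as two small pieces: a reusable routine with your feedback built in, and a rule for when it runs next. This is a rough illustration, not how Claude implements skills or scheduling. The function names, topics, dates and links are hypothetical, and it assumes local time with no time zone handling.

```python
from datetime import datetime, timedelta


def next_run(now, weekday=0, hour=9):
    """The schedule: next Monday (weekday 0) at 9 a.m., strictly after now."""
    days_ahead = (weekday - now.weekday()) % 7
    candidate = (now + timedelta(days=days_ahead)).replace(
        hour=hour, minute=0, second=0, microsecond=0
    )
    if candidate <= now:  # this week's slot has already passed
        candidate += timedelta(days=7)
    return candidate


def weekly_report(items, run_time, excluded_topics):
    """The skill: keep the past week's items, minus topics you ruled out."""
    cutoff = run_time - timedelta(days=7)
    return [
        f"{item['date']:%Y-%m-%d} {item['title']} {item['link']}"
        for item in items
        if cutoff <= item["date"] <= run_time
        and item["topic"] not in excluded_topics
    ]


# Made-up items: one to keep, one outside your area, one too old.
items = [
    {"title": "Item A", "topic": "my area", "date": datetime(2024, 1, 5),
     "link": "https://example.org/a"},
    {"title": "Item B", "topic": "other area", "date": datetime(2024, 1, 4),
     "link": "https://example.org/b"},
    {"title": "Item C", "topic": "my area", "date": datetime(2023, 12, 20),
     "link": "https://example.org/c"},
]

run_time = next_run(datetime(2024, 1, 3, 12, 0))  # a Wednesday
report = weekly_report(items, run_time, excluded_topics={"other area"})
print(run_time)  # 2024-01-08 09:00:00
print(report)    # ['2024-01-05 Item A https://example.org/a']
```

Calling `weekly_report` yourself is like triggering the skill. Having a scheduler call it at each `next_run` time is what lets it run without you. In standard cron syntax, the same schedule is `0 9 * * 1`.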

Find the edge of Claude’s evolving capabilities

AI capabilities are advancing rapidly. To stay AI-fluent, you’ll need to keep adapting, keep experimenting, and think bigger about what’s possible. By the end of this section you will have a first-hand sense of how far AI can go today, and a more ambitious version of one of your own ideas.

Set benchmarks for the progress that matters to you

New models come out often, and their public scores say little about your own work. This section gives you a repeatable way to measure whether AI is getting better at the tasks you care about, and to decide in advance what you will do when it is. By the end of this section you will have your own benchmark, so when a new model comes out you can tell in minutes whether it is better at your work.
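One way to make the comparison repeatable is to score both models on the same five tasks and apply a rule you fixed beforehand. This is a minimal sketch: the task names, the 0 to 2 scale, the switching rule and the scores are all assumptions made up for illustration, not results from any real model.

```python
# Hypothetical task names; replace them with five tasks from your own work.
TASKS = ["task_1", "task_2", "task_3", "task_4", "task_5"]

# Assumed rule, decided in advance: switch only if the total improves by at
# least this many points and no single task gets worse.
MIN_GAIN = 2


def compare(current, candidate, min_gain=MIN_GAIN):
    """Compare two sets of scores (0 = fail, 1 = partial, 2 = pass)."""
    gain = sum(candidate[t] - current[t] for t in TASKS)
    regressions = [t for t in TASKS if candidate[t] < current[t]]
    return {
        "gain": gain,
        "regressions": regressions,
        "switch": gain >= min_gain and not regressions,
    }


# Made-up scores that you would assign by hand after reading each answer.
current_model = dict(zip(TASKS, [2, 1, 1, 0, 2]))
new_model = dict(zip(TASKS, [2, 2, 1, 1, 2]))

result = compare(current_model, new_model)
print(result)  # {'gain': 2, 'regressions': [], 'switch': True}
```

Listing regressions separately matters because a higher total can hide a drop on the task you rely on most. Five tasks is a small sample, so treat a narrow gain as a reason to look closer.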