AI Fluency for Scientists (beta)

A structured program that teaches you how to approach your work in an AI-fluent way.

40 lessons · 3 hr · No completion badge

What you’ll learn

By the end of this course, you’ll be able to:

  • Get help analyzing sensitive data without sharing the data
  • Ask for answers you can check, with the code, assumptions and sources shown
  • Hand off a whole workflow, and test whether you can trust the result

Each lesson takes 2 to 7 minutes, and most of them are hands-on exercises in Claude.

What you will build

  • A workspace where Claude already knows your research, so you stop explaining it
  • An agent that finds the new papers in your field and reports to you every week
  • A five-task benchmark that shows whether a new model is better at your work

Who this course is for

Working scientists in the life sciences: bench, computational or clinical. No AI experience needed.

Lay the groundwork

Before you give an AI your work, plan how you will collaborate with it and decide what data you feel comfortable sharing. By the end of this section you will understand different approaches to collaborating with AI, and you will have rules for what you want to share.
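
One possible sharing rule is “share the shape of the data, not the values.” This minimal sketch shows what that could look like, assuming your data is a CSV file. The function names, column names and sample rows are made up for illustration, and this is not necessarily the approach the course teaches.

```python
import csv
import io


def infer_type(values):
    """Label a column as 'empty', 'number' or 'text' from its values."""
    filled = [v for v in values if v.strip()]
    if not filled:
        return "empty"
    try:
        for v in filled:
            float(v)  # raises ValueError on the first non-numeric value
    except ValueError:
        return "text"
    return "number"


def describe_csv(handle):
    """Hypothetical helper: report row count and column types, never the values."""
    reader = csv.DictReader(handle)
    rows = list(reader)
    columns = {
        name: infer_type([row[name] or "" for row in rows])
        for name in reader.fieldnames
    }
    return {"rows": len(rows), "columns": columns}


# Made-up data standing in for a real file.
sample = io.StringIO("sample_id,size_mm,response\nA1,12.5,yes\nA2,9.0,no\n")
summary = describe_csv(sample)
print(summary)
```

You could paste a summary like this into a chat, ask for analysis code, and run that code on your own computer. Column names can be sensitive too, so check them against your rules first.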

Give AI the context and goals it needs

AIs tend to give generic answers unless they have context about your work. This section shows you what an AI needs to know to be helpful, and how to make that context persist between sessions. By the end of this section you will have an AI that already knows your research, your methods and your goals, plus five experiments to try with it.

  • Lesson 13: Let Claude interview you (7 min)

    You do not have to guess what context Claude needs. You can ask Claude to interview you, so that it draws out what it needs to know about your work.

    In this exercise Claude will interview you and use your answers to fill in the files you set up. Then you will give your five experiments a file of their own.

    Try it in Claude

    1. Go to your course chat, where Claude set up your folder and files. Attach the “sharing rules” file from lesson 5. If you can't find the file, ask Claude for help.

    In your course chat:

    Add the attached “sharing rules” file to my folder.

    Then interview me so you can fill in the files you set up for me. Ask one question at a time, ten at most.

    Then fill in the files and keep me updated on what you are doing.

    2. Answer Claude’s questions one at a time. Type or speak, and keep it quick. Rough answers are fine. Stay within your sharing rules.

    3. Open the files yourself and read them. Don’t rely on the summary Claude shows you in the chat. Leave the chat and go to the folder Claude set up for you:

      On your computer: open Finder (Mac) or File Explorer (Windows), go to the folder, and double-click each file.

      In a cloud drive, such as Google Drive: open the drive in your browser, go to the folder, and click each file.

      Can’t find the folder? Ask Claude: “Where exactly did you save my files? Give me the full location.”

    4. Give your five experiments a file of their own. You will use it to track what happens when you try them.

    In the same chat:

    Add a file called “experiments” to my folder, as a table with three columns: Experiment, Hypothesis and Results. Fill in the first two columns with the five experiments you gave me earlier in this conversation and the hypothesis for each, one experiment per row. Leave the Results column empty.

    Tell me if any experiment needs material that my sharing rules say not to share, and suggest an openly available substitute.

    5. Open the experiments file. You should see five rows, with the Results column empty. Fill in a result each time you try an experiment.
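
If you are comfortable running a script, the check on the experiments file can be sketched in code. This minimal sketch assumes Claude saved the table as a CSV file, which it may not have done. The name check_experiments and the sample rows are made up for illustration.

```python
import csv
import io

EXPECTED_COLUMNS = ["Experiment", "Hypothesis", "Results"]


def check_experiments(handle, expected_rows=5):
    """Hypothetical helper: return a list of problems (empty if none are found)."""
    reader = csv.DictReader(handle)  # assumption: the file is a CSV
    if reader.fieldnames != EXPECTED_COLUMNS:
        return [f"unexpected columns: {reader.fieldnames}"]

    rows = list(reader)
    problems = []
    if len(rows) != expected_rows:
        problems.append(f"expected {expected_rows} rows, found {len(rows)}")

    for number, row in enumerate(rows, start=1):
        # The first two columns should be filled in.
        for column in ("Experiment", "Hypothesis"):
            if not (row[column] or "").strip():
                problems.append(f"row {number}: {column} is empty")
        # Results should be blank until you have tried the experiment.
        if (row["Results"] or "").strip():
            problems.append(f"row {number}: Results should still be empty")
    return problems


# Made-up file with five rows and an empty Results column.
sample = "Experiment,Hypothesis,Results\n" + "".join(
    f"Task {n},Guess {n},\n" for n in range(1, 6)
)
print(check_experiments(io.StringIO(sample)))  # []
```

The script checks only the layout. You still need to read the rows to see whether they are the experiments you meant.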

    What the file might look like

    This file belongs to a postdoc who studies why some breast tumors stop responding to hormone therapy. The Results column is empty, because they haven’t tried any of the experiments yet.

    | Experiment | Hypothesis | Results |
    | --- | --- | --- |
    | Have Claude draft the weekly imaging plan from the protocol and the microscope bookings. | Claude can save me an hour of planning each week. | |
    | Ask Claude to flag outliers in my organoid size measurements before I analyze them. | Claude can make my analysis more reliable by catching bad wells that I miss by eye. | |
    | Have Claude list new papers on endocrine resistance every Monday. | Claude can keep me up to date by scanning journals I wouldn’t otherwise look at. | |
    | Ask Claude to critique my figure drafts as a skeptical reviewer would. | Claude can make my figures clearer by raising objections before my PI sees them. | |
    | Have Claude write a script that matches image files to plate maps. | Claude can save me two hours of matching by hand in every experiment. | |

    The example is made up to show the idea.
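
To give a sense of the last experiment, here is a minimal sketch of a script that matches image files to a plate map. It assumes 96-well plates and file names of the form plate_well.tif, such as plate1_B07.tif. The naming pattern, the function name and the conditions are all made up, and what Claude writes for you will depend on your own files.

```python
import re

# Assumed naming pattern: <plate>_<row letter A-H><column number>.tif or .tiff
WELL_PATTERN = re.compile(
    r"^(?P<plate>[^_]+)_(?P<row>[A-H])(?P<col>\d{1,2})\.tiff?$", re.IGNORECASE
)


def match_images(filenames, plate_map):
    """Hypothetical helper: pair each file with its condition, and list the rest."""
    matched, unmatched = {}, []
    for name in filenames:
        found = WELL_PATTERN.match(name)
        if found is None:
            unmatched.append(name)  # the name does not follow the pattern
            continue
        # Normalize "b7" and "B07" to the same well label.
        well = f"{found['row'].upper()}{int(found['col']):02d}"
        key = (found["plate"], well)
        if key in plate_map:
            matched[name] = plate_map[key]
        else:
            unmatched.append(name)  # the well is missing from the plate map
    return matched, unmatched


# Made-up plate map: (plate, well) -> condition.
plate_map = {("plate1", "B07"): "control", ("plate1", "C03"): "treated"}
files = ["plate1_B07.tif", "plate1_c3.tiff", "plate1_D01.tif", "notes.txt"]
matched, unmatched = match_images(files, plate_map)
print(matched)
print(unmatched)  # ['plate1_D01.tif', 'notes.txt']
```

The script lists unmatched files instead of dropping them, so you can see what it could not place and check those files by hand.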

    Key takeaway

    You don’t have to guess what context Claude needs. When a task depends on knowledge that is in your head, ask Claude to interview you and to write down the answers.

Build good habits for working with AI

How you work with an AI affects the result as much as what you ask for. The habits in this section apply to any task and any AI tool, and they keep you in control of your work. By the end of this section you will have seven habits that get you better results while the thinking and the decisions stay yours.

Learn to work agentically

In a chat, you direct every step, so the AI saves you time only while you are there. This section shows you how to hand over a whole workflow, and how to know whether you can trust the result. By the end of this section you will have a tested skill that does part of your work the way you would, and an agent that reports on your field every week.
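
One simple way to test a handed-off workflow is to run it on cases you have already done by hand and look at where the answers differ. This minimal sketch assumes each case has one short answer. The function name, well labels and answers are made up, and the course may test skills differently.

```python
def find_disagreements(expected, produced):
    """Hypothetical helper: map each differing case to (your answer, AI answer)."""
    return {
        case: (answer, produced.get(case))  # None means the AI skipped the case
        for case, answer in expected.items()
        if produced.get(case) != answer
    }


# Made-up quality calls for four wells.
by_hand = {"A01": "keep", "A02": "flag", "A03": "keep", "A04": "keep"}
by_ai = {"A01": "keep", "A02": "keep", "A03": "keep", "A04": "keep"}

differences = find_disagreements(by_hand, by_ai)
print(f"{len(by_hand) - len(differences)} of {len(by_hand)} agree")  # 3 of 4 agree
print(differences)  # {'A02': ('flag', 'keep')}
```

The list of differences matters more than the count. Here the one miss is the only well that should have been flagged.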

Find the edge of Claude's evolving capabilities

AI capabilities are advancing rapidly. To be truly AI-literate, you'll need to stay adaptable, keep an experimental mindset, and learn to think bigger about what's possible. By the end of this section you will have a first-hand sense of how far AI can go today, and a more ambitious version of one of your own ideas.

Set benchmarks for the progress that matters to you

New models come out often, and their public scores say little about your own work. This section gives you a repeatable way to measure whether AI is getting better at the tasks you care about, and to decide in advance what you will do when it is. By the end of this section you will have your own benchmark, so when a new model comes out you can tell in minutes whether it is better at your work.
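
As a rough picture of a five-task benchmark with a decision made in advance, here is a minimal sketch. It assumes you score each task yourself from 0 to 2, and that you switch models only if the total rises by at least 2 points with no task getting worse. The scale, the rule, the task names and the scores are all made up for illustration.

```python
def compare_models(current, candidate, min_gain=2):
    """Hypothetical helper: apply a switching rule fixed before testing."""
    if current.keys() != candidate.keys():
        raise ValueError("both models must be scored on the same tasks")
    gain = sum(candidate.values()) - sum(current.values())
    # Tasks where the new model scored lower than the current one.
    regressions = [task for task in current if candidate[task] < current[task]]
    # Assumed rule: enough total gain and no task got worse.
    switch = gain >= min_gain and not regressions
    return {"gain": gain, "regressions": regressions, "switch": switch}


# Made-up scores: 0 = failed, 1 = usable with edits, 2 = usable as is.
current = {"plan": 1, "outliers": 1, "papers": 2, "critique": 1, "script": 0}
candidate = {"plan": 2, "outliers": 1, "papers": 2, "critique": 1, "script": 2}

verdict = compare_models(current, candidate)
print(verdict)  # {'gain': 3, 'regressions': [], 'switch': True}
```

Five tasks is a small sample, and a model can answer the same prompt differently from one run to the next, so it may be worth repeating each task before you act on a close result.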