AI Fluency for Scientists (beta)

A structured program that teaches you how to approach your work in an AI-fluent way.

40 lessons · 3 hr · No completion badge

What you’ll learn

By the end of this course, you’ll be able to:

  • Get help analyzing sensitive data without sharing the data
  • Ask for answers you can check, with the code, assumptions and sources shown
  • Hand off a whole workflow, and test whether you can trust the result

Each lesson takes 2 to 7 minutes, and most of them are hands-on exercises in Claude.

What you will build

  • A workspace where Claude already knows your research, so you stop explaining it
  • An agent that finds the new papers in your field and reports to you every week
  • A five-task benchmark that shows whether a new model is better at your work

Who this course is for

Working scientists in the life sciences: bench, computational or clinical. No AI experience needed.

Lay the groundwork

Before you give an AI your work, plan how you will collaborate with it and what data you are comfortable sharing. By the end of this section you will understand different ways to collaborate with AI, and you will have your own rules for what to share.

Give AI the context and goals it needs

AIs tend to give generic answers unless they have context about your work. This section shows you what an AI needs to know to be helpful, and how to make that context persist between sessions. By the end of this section you will have an AI that already knows your research, your methods and your goals, plus five experiments to try with it.

Build good habits for working with AI

How you work with an AI affects the result as much as what you ask for. These habits apply to any task and any AI tool, and they keep you in control of your work and your decisions. By the end of this section you will have seven habits that get you better results from any AI tool, while the thinking and the decisions stay yours.

Learn to work agentically

In a chat, you direct every step, so the AI saves you time only while you are there. This section shows you how to hand over a whole workflow, and how to know whether you can trust the result. By the end of this section you will have a tested skill that does part of your work the way you would, and an agent that reports on your field every week.

Find the edge of Claude's evolving capabilities

AI capabilities are advancing rapidly. To be truly AI literate, you'll need to stay adaptive, keep an experimental mindset, and learn to think bigger about what's possible. By the end of this section you will have a first-hand sense of how far AI can go today, and a more ambitious version of one of your own ideas.

  • Lesson 34: Push the data capabilities: bring your data together (3 min)

    One way AI can transform your work is through what it does with data. It can reconcile different kinds of data, handle huge amounts of it, and work with data that is unorganized, messy or qualitative.

    Many research questions span data that is kept in separate places. Joining it by hand is possible but slow, so those questions often go unanswered.

    In this exercise you will give Claude two very different open datasets and ask it to bring them together. Then you will ask what data you should collect next.

    Try it in Claude

    The two datasets describe the same protein and have little else in common:

    • A 3D structure. The positions of the atoms in human hemoglobin, measured by X-ray crystallography. It is mostly coordinates.
    • Written notes on genetic variants. A curated record of the variants found in one of hemoglobin’s two kinds of chain, summarized from published papers. It is mostly text.
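
    If you are curious how little the two files share, here is a minimal sketch of reading each one. It assumes the structure is in the fixed-column PDB text format, that chain B is a beta chain, and that the notes are in UniProt's plain-text format. The function names are hypothetical, and the coordinates and note text are placeholders, not real records.

```python
import re

# Placeholder ATOM records: the coordinates are made up for illustration.
PDB_SAMPLE = """\
ATOM      1  N   GLU B   6       0.500   1.500   2.500
ATOM      2  CA  GLU B   6       1.000   2.000   3.000
ATOM      3  CA  VAL A   1       4.000   5.000   6.000
"""

# Placeholder feature lines: the note text is made up for illustration.
NOTES_SAMPLE = """\
FT   VARIANT         7
FT                   /note="E -> V (placeholder note: sickle cell
FT                   variant)"
"""


def read_ca_coords(pdb_text, chain):
    """Hypothetical helper: map residue number to (name, xyz) for one chain."""
    residues = {}
    for line in pdb_text.splitlines():
        # Keep one atom per residue (the alpha carbon, CA) from the chosen chain.
        if line.startswith("ATOM") and line[12:16].strip() == "CA" and line[21] == chain:
            xyz = (float(line[30:38]), float(line[38:46]), float(line[46:54]))
            residues[int(line[22:26])] = (line[17:20], xyz)
    return residues


def read_variant_notes(notes_text):
    """Hypothetical helper: list (position, from, to, note) for single substitutions."""
    # Join the feature lines so that notes wrapped over several lines become one string.
    features = " ".join(
        line[5:].strip() for line in notes_text.splitlines() if line.startswith("FT")
    )
    # Ranges and deletions do not match this pattern and are skipped.
    pattern = r'VARIANT\s+(\d+)\s+/note="([A-Z]) -> ([A-Z]) \((.*?)\)"'
    return [(int(pos), ref, alt, note) for pos, ref, alt, note in re.findall(pattern, features)]


coords = read_ca_coords(PDB_SAMPLE, chain="B")  # assumption: chain B is a beta chain
variants = read_variant_notes(NOTES_SAMPLE)
print(coords)    # {6: ('GLU', (1.0, 2.0, 3.0))}
print(variants)  # [(7, 'E', 'V', 'placeholder note: sickle cell variant')]
```

    The only link between the two results is a position and an amino acid, and even the amino acid is written differently: GLU in one file, E in the other.
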

    1. Download both files: the 3D structure from the Protein Data Bank and the notes on variants from UniProt. If one opens as text in your browser, save the page as a file.

    2. Go to your course chat and attach both files. Ask Claude to bring them together.

    Send with the two files:

    Here are two very different datasets about human hemoglobin: its 3D structure, and notes on the known variants of its beta chain.

    Bring them together. Read the note on each variant, group the variants by the effect it describes, and show them on a 3D structure that I can rotate and click. Then tell me what pattern appears that I couldn't see in either dataset alone.

    3. Explore what Claude made. Then check one variant: find the sickle cell variant and click it. The two datasets number their positions differently: the notes count the starting methionine, which is removed from the mature protein. So the variant is at position 7 in the notes and position 6 in the structure. See whether Claude noticed.

    4. Ask what to collect next. A new view of existing data is most useful when it points to the next piece of research.

    In the same chat:

    What data should I go and collect that would build on what this analysis suggests? Give me three options. For each one, say what question it would answer and what result would surprise you.
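
    The sickle cell check above can also be done for many positions at once. This minimal sketch tries a few numbering shifts and keeps the one under which the amino acids in the notes best match the structure. It assumes a single constant shift applies to the whole chain. The name best_offset is hypothetical, and every entry other than the sickle cell one is a placeholder, not a real variant record.

```python
# First eight residues of the mature beta chain, numbered as in the structure.
structure = dict(enumerate("VHLTPEEK", start=1))

# (position in the notes, original amino acid, label).
# Only the sickle cell entry is a real variant; the rest are placeholders.
notes = [
    (2, "V", "placeholder"),
    (3, "H", "placeholder"),
    (7, "E", "sickle cell"),
    (9, "K", "placeholder"),
]


def count_matches(variants, residues, offset):
    """Count variants whose original amino acid matches the structure after shifting."""
    return sum(residues.get(pos + offset) == ref for pos, ref, _ in variants)


def best_offset(variants, residues, candidates=range(-3, 4)):
    """Hypothetical helper: pick the shift with the most matches.

    Assumption: one constant shift holds for the whole chain.
    """
    return max(candidates, key=lambda offset: count_matches(variants, residues, offset))


offset = best_offset(notes, structure)
print(offset)      # -1
print(7 + offset)  # 6, the sickle cell position in the structure
```

    Checking several positions matters here. Positions 6 and 7 in the structure are both glutamate (E), so the amino acid of the sickle cell variant matches whether or not the numbering was corrected.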

    Key takeaway

    Bringing very different kinds of data together used to be so slow that it was often not attempted. Now you can ask for it, look for the pattern that neither dataset shows alone, and use that pattern to decide what to collect next.

Set benchmarks for the progress that matters to you

New models come out often, and their public scores say little about your own work. This section gives you a repeatable way to measure whether AI is getting better at the tasks you care about, and to decide in advance what you will do when it is. By the end of this section you will have your own benchmark, so when a new model comes out you can tell in minutes whether it is better at your work.
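
As one possible picture of that idea, here is a minimal sketch, assuming you grade five fixed tasks as pass or fail and write down your decision rule before testing. The task names, the results, the compare function and the rule itself are all hypothetical, not the course's method.

```python
# Hypothetical names for five tasks you rerun unchanged on every new model.
TASKS = ["task_1", "task_2", "task_3", "task_4", "task_5"]

# Assumed rule, fixed in advance: switch only if the new model passes at least
# this many tasks the current one fails, and fails none the current one passes.
MIN_GAINED = 1


def compare(current, candidate):
    """Hypothetical helper: compare two sets of pass/fail grades task by task."""
    gained = [t for t in TASKS if candidate[t] and not current[t]]
    lost = [t for t in TASKS if current[t] and not candidate[t]]
    switch = len(gained) >= MIN_GAINED and not lost
    return {"gained": gained, "lost": lost, "switch": switch}


# Placeholder grades, not measurements of any real model.
current_model = dict(zip(TASKS, [True, True, False, False, True]))
new_model = dict(zip(TASKS, [True, True, True, False, True]))

result = compare(current_model, new_model)
print(result)  # {'gained': ['task_3'], 'lost': [], 'switch': True}
```

Comparing task by task, rather than by total score, shows when a gain on one task hides a loss on another.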