AI Fluency for Scientists (beta)

A structured program that teaches you how to work fluently with AI.

40 lessons · 3 hr · No completion badge

What you’ll learn

By the end of this course, you’ll be able to:

  • Get help analyzing sensitive data without sharing the data
  • Ask for answers you can check, with the code, assumptions and sources shown
  • Hand off a whole workflow, and test whether you can trust the result

Each lesson takes 2 to 7 minutes, and most are hands-on exercises in Claude.

What you will build

  • A workspace where Claude already knows your research, so you stop explaining it
  • An agent that finds the new papers in your field and reports to you every week
  • A five-task benchmark that shows whether a new model is better at your work

Who this course is for

Working scientists in the life sciences: bench, computational or clinical. No AI experience needed.

Lay the groundwork

Before you give an AI your work, plan how you will collaborate with it and decide what data you are comfortable sharing. By the end of this section you will understand different approaches to collaborating with AI and have rules for what you share.

Give AI the context and goals it needs

AIs tend to give generic answers unless they have context about your work. This section shows you what an AI needs to know to be helpful, and how to make that context persist between sessions. By the end of this section you will have an AI that already knows your research, your methods and your goals, plus five experiments to try with it.

Build good habits for working with AI

How you work with an AI affects the result as much as what you ask for. These habits apply to any task and any AI tool, and they keep you in control of your work and your decisions. By the end of this section you will have seven habits that get you better results from any AI tool, while the thinking and the decisions stay yours.

Learn to work agentically

In a chat, you direct every step, so the AI saves you time only while you are there. This section shows you how to hand over a whole workflow, and how to know whether you can trust the result. By the end of this section you will have a tested skill that does part of your work the way you would, and an agent that reports on your field every week.

Find the edge of Claude's evolving capabilities

AI capabilities are advancing rapidly. To stay AI-literate, you'll need to adapt, keep an experimental mindset, and think bigger about what's possible. By the end of this section you will have a first-hand sense of how far AI can go today, and a more ambitious version of one of your own ideas.

  • Lesson 33. Push the visualization capabilities: ask what it can show you (5 min)

    One way AI can transform your work is through visuals. It can make things you would not have the time or the skills to make yourself, such as detailed 3D renderings, animations and interactive figures.

    In this exercise you will pick an open dataset, ask Claude what it could show you that you might not know it can make, and have it build one of its ideas. Then you will ask it to make the figure more interactive.

    Try it in Claude

    1. Pick one of these three open datasets and download it. If it opens as text in your browser, save the page as a file.

    Pick one

    Size, mass, orbit and distance.

    Every confirmed planet outside our solar system, a spreadsheet file.

    Download from NASA Exoplanet Archive

    Source: NASA Exoplanet Archive, operated by Caltech. Credit it if you publish from this data.

    1. Go to your course chat and attach the file.

    Send with the file:

    Tell me in two lines what is in this file.

    1. Ask what Claude could show you.

    In the same chat:

    What could you show me from this data that I might not know you can make? Give me three ideas, including 3D, animated or interactive figures. For each one, say what I would see that I can't see now.

    1. Pick the idea that interests you most, and ask Claude to build it.

    In the same chat:

    Build idea number [the number of the idea you picked].

    1. Check three values in the figure against the data they came from. Open the file to see that data. A first version may have faults, such as a wrong label, missing points or a control that does nothing. Tell Claude what you see and ask it to fix it.

    2. Now make the figure more interactive.

    In the same chat:

    Now make this figure more interactive, so that I can explore the data and not only look at it. Let me choose what is shown and what is compared, step or play through it, and click any point to see the values behind it.

    Then give me one question about this data that I could only answer by playing with the figure.

    Key takeaway

    You can’t ask for what you don’t know is possible. Before you tell an AI what to make, ask what it could make.
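
If you would rather script the three-value check from this exercise, here is a minimal sketch. It assumes your file is a CSV with one row per object, and that any header notes start with "#". The column names, the sample rows, the 1% tolerance and both function names are hypothetical; swap in your own.

```python
import csv
import math


def load_rows(text, key):
    """Index CSV rows by the `key` column, skipping '#' comment lines.

    Assumption: one row per key. If a key repeats, the last row wins.
    """
    lines = [line for line in text.splitlines() if not line.startswith("#")]
    return {row[key]: row for row in csv.DictReader(lines)}


def spot_check(rows, readings, rel_tol=0.01):
    """Compare values read off the figure with the values in the file."""
    results = []
    for name, column, shown in readings:
        # Empty string if the row, the column or the cell is absent.
        raw = (rows.get(name, {}).get(column) or "").strip()
        if not raw:
            status = "missing"   # the figure shows a value the file lacks
        elif math.isclose(float(raw), shown, rel_tol=rel_tol):
            status = "match"     # within the tolerance, allowing for rounding
        else:
            status = "mismatch"  # report this one back to Claude
        results.append((name, column, status))
    return results


# Hypothetical placeholder data, not real measurements.
SAMPLE = """# header note
name,radius,period
Planet A,1.10,12.5
Planet B,2.40,
Planet C,0.80,3.2
"""

# Three hypothetical values read off the figure: (row, column, value shown).
READINGS = [
    ("Planet A", "radius", 1.1),
    ("Planet B", "period", 40.0),
    ("Planet C", "period", 32.0),
]

for result in spot_check(load_rows(SAMPLE, "name"), READINGS):
    print(result)
```

A "missing" result is kept separate from a "mismatch" because the two point to different faults: a value plotted where the file has none, versus a value plotted in the wrong place.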

Set benchmarks for the progress that matters to you

New models come out often, and their public scores say little about your own work. This section gives you a repeatable way to measure whether AI is getting better at the tasks you care about, and to decide in advance what you will do when it is. By the end of this section you will have your own benchmark, so when a new model comes out you can tell in minutes whether it is better at your work.
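
One way such a benchmark could be recorded is sketched below: five fixed tasks, each with a pass mark and an action chosen before you run the new model. The 0 to 5 scale, the task names, the scores and the function name are all hypothetical, and this is not the course's own template.

```python
from dataclasses import dataclass


@dataclass(frozen=True)
class Task:
    name: str
    pass_mark: int  # score (assumed 0 to 5 scale) you count as good enough
    action: str     # what you decided in advance to do once a model passes


def compare(tasks, old, new):
    """Compare two models' scores on the same tasks."""
    better = [t.name for t in tasks if new[t.name] > old[t.name]]
    worse = [t.name for t in tasks if new[t.name] < old[t.name]]
    # Act only where the new model reaches a mark the old model missed.
    actions = [t.action for t in tasks if old[t.name] < t.pass_mark <= new[t.name]]
    return {"better": better, "worse": worse, "actions": actions}


# Hypothetical tasks and scores, for illustration only.
TASKS = [
    Task("summary", 4, "use it for first-pass reading"),
    Task("script", 4, "let it draft analysis code"),
    Task("figure", 4, "let it draft figures"),
    Task("methods", 4, "ask it to review methods sections"),
    Task("protocol", 4, "let it draft protocols"),
]
OLD = {"summary": 3, "script": 2, "figure": 1, "methods": 4, "protocol": 2}
NEW = {"summary": 4, "script": 3, "figure": 4, "methods": 3, "protocol": 2}

print(compare(TASKS, OLD, NEW))
```

Listing the tasks that got worse matters as much as listing the ones that improved, since a newer model can gain on one task and slip on another.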