AI Fluency for Scientists (beta)

A structured program that teaches you to use AI fluently in your work.

40 lessons · 3 hr · No completion badge

What you’ll learn

By the end of this course, you’ll be able to:

  • Get help analyzing sensitive data without sharing the data
  • Ask for answers you can check, with the code, assumptions and sources shown
  • Hand off a whole workflow, and test whether you can trust the result

Each lesson takes 2 to 7 minutes, and most of them are hands-on exercises in Claude.

What you will build

  • A workspace where Claude already knows your research, so you stop explaining it
  • An agent that finds the new papers in your field and reports to you every week
  • A five-task benchmark that shows whether a new model is better at your work

Who this course is for

Working scientists in the life sciences: bench, computational or clinical. No AI experience needed.

Lay the groundwork

Before you give an AI your work, plan how you will collaborate with it and decide what data you are comfortable sharing. By the end of this section you will understand different approaches to collaborating with AI, and you will have rules for what you share.

  • Lesson 4: Read your AI tool’s privacy policy (3 min)

    When you share your work with an AI tool, you should know how that work is stored and used.

    In this exercise you will ask Claude questions about its privacy policy, and then check the answers yourself.

    Try it in Claude

    1. Open claude.ai, start a new chat and send the prompt below, which links to Claude’s privacy policy. If Claude can’t open the link, turn on web search or attach the document. (Team and Enterprise plans are covered by Anthropic’s Commercial Terms and Data Processing Addendum, or by your institution’s own agreement. Ask your administrator which applies, and give Claude that document instead.)

        Read this privacy policy: https://www.anthropic.com/legal/privacy

        Answer the questions below from this document only.
        1. How is my data used and stored?
        2. Is my data used to train models, and what choices do I have?

        For each question, give me a short answer and cite the specific language from the privacy policy.

    2. Find each quote in the policy and read the whole section around it. Claude’s citations tell you where to look, so you can validate its answers.

    3. In the same chat, ask Claude for a diagram of where your material goes:

        Make me a diagram of what happens to something I upload, according to this document.

    4. If you’d like to change any settings based on Claude’s answers, follow its instructions to do so.

    A privacy policy tells you what the provider does with your material. Keep in mind that your institution, your funders and your data agreements decide what you can share, and their rules may be stricter.

    Key takeaway

    Read the privacy policy of any AI tool you plan to share data with. An AI can help you answer questions about a document, and you can validate the answers yourself. Policies change, so reread them from time to time.
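
If you are comfortable with a little code, the first part of that validation (is each quote really in the document?) can be scripted. This is a minimal sketch, not part of the lesson: it assumes you have pasted the policy text and Claude’s quotes into a script. The function names are hypothetical, and the policy text and quotes are placeholders, not language from any real policy.

```python
import re

# Map curly quotes to straight ones so typography alone does not break a match.
STRAIGHT_QUOTES = str.maketrans(
    {"\u2018": "'", "\u2019": "'", "\u201c": '"', "\u201d": '"'}
)


def normalize(text):
    """Straighten quotes, collapse runs of whitespace and lowercase (hypothetical helper)."""
    return re.sub(r"\s+", " ", text.translate(STRAIGHT_QUOTES)).strip().lower()


def check_quotes(policy_text, quotes):
    """Return {quote: True if it appears word for word in the policy} (hypothetical helper)."""
    policy = normalize(policy_text)
    return {quote: normalize(quote) in policy for quote in quotes}


# Placeholder text, not taken from any real policy. Replace with your own.
policy_text = """Example Corp stores uploads for 30 days.
You can delete your
account at any time."""
quotes = [
    "You can delete your account at any time.",
    "Uploads are never stored.",
]

results = check_quotes(policy_text, quotes)
for quote, found in results.items():
    print("found" if found else "MISSING", "|", quote)
```

A match only shows that the words are in the document. You still need to read the section around each quote to see whether it means what the answer says, and a missing quote may be a paraphrase that is worth looking up by hand.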

Give AI the context and goals it needs

AIs tend to give generic answers unless they have context about your work. This section shows you what an AI needs to know to be helpful, and how to make that context persist between sessions. By the end of this section you will have an AI that already knows your research, your methods and your goals, plus five experiments to try with it.

Build good habits for working with AI

How you work with an AI affects the result as much as what you ask for. These habits apply to any task and any AI tool, and they keep you in control of your work and your decisions. By the end of this section you will have seven habits that get you better results from any AI tool, while the thinking and the decisions stay yours.

Learn to work agentically

In a chat, you direct every step, so the AI saves you time only while you are there. This section shows you how to hand over a whole workflow, and how to know whether you can trust the result. By the end of this section you will have a tested skill that does part of your work the way you would, and an agent that reports on your field every week.

Find the edge of Claude’s evolving capabilities

AI capabilities are advancing rapidly. To be truly AI literate, you’ll need to stay adaptive, keep an experimental mindset, and learn to think bigger about what’s possible. By the end of this section you will have a first-hand sense of how far AI can go today, and a more ambitious version of one of your own ideas.

Set benchmarks for the progress that matters to you

New models come out often, and their public scores say little about your own work. This section gives you a repeatable way to measure whether AI is getting better at the tasks you care about, and to decide in advance what you will do when it is. By the end of this section you will have your own benchmark, so when a new model comes out you can tell in minutes whether it is better at your work.
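
As a rough picture of what a repeatable benchmark with a decision made in advance could look like, here is a minimal sketch, not the course’s own method. It assumes five tasks with short known answers, exact-match scoring and a rule to switch models only for a gain of at least two tasks. The tasks, names, threshold and both sets of model answers are hypothetical placeholders, not real results.

```python
# Hypothetical tasks with known answers. Replace them with tasks from your own work.
BENCHMARK = {
    "Reverse complement of ATGC?": "gcat",
    "Standard start codon in mRNA?": "aug",
    "mL of 10 mM stock needed for 100 mL at 1 mM?": "10",
    "Chromosomes in a typical human somatic cell?": "46",
    "Bonferroni threshold for alpha 0.05 and 10 tests?": "0.005",
}

# Assumed rule, fixed before testing: switch only for a gain of 2 or more tasks.
MIN_GAIN = 2


def score(answers):
    """Count answers that match the expected value, ignoring case and outer spaces."""
    return sum(
        answer.strip().lower() == expected
        for answer, expected in zip(answers, BENCHMARK.values())
    )


def should_switch(current_answers, new_answers):
    """Apply the rule decided in advance."""
    return score(new_answers) - score(current_answers) >= MIN_GAIN


# Made-up answers, listed in the same order as the tasks. Not real model output.
current_model = ["TACG", "AUG", "10", "46", "0.05"]
new_model = ["GCAT", "AUG", "10", "46", "0.005"]

print("current:", score(current_model), "new:", score(new_model))  # current: 3 new: 5
print("switch:", should_switch(current_model, new_model))  # switch: True
```

Writing the threshold down before you see any results keeps you from moving it to fit a model you already like. Exact matching suits only short answers; for open-ended tasks you would likely grade each answer yourself against criteria written beforehand.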