AI Fluency for Scientists (beta)

A structured program that teaches you to use AI fluently in your research.

40 lessons · 3 hr · No completion badge

What you’ll learn

By the end of this course, you’ll be able to:

  • Get help analyzing sensitive data without sharing the data
  • Ask for answers you can check, with the code, assumptions and sources shown
  • Hand off a whole workflow, and test whether you can trust the result

Each lesson takes 2 to 7 minutes, and most of them are hands-on exercises in Claude.

What you will build

  • A workspace where Claude already knows your research, so you stop explaining it
  • An agent that finds the new papers in your field and reports to you every week
  • A five-task benchmark that shows whether a new model is better at your work

Who this course is for

Working scientists in the life sciences: bench, computational or clinical. No AI experience needed.

Lay the groundwork

Before you give an AI your work, plan how you will collaborate with it and decide what data you are comfortable sharing. By the end of this section you will understand the different ways to collaborate with AI and have your own rules for what to share.

Give AI the context and goals it needs

AIs tend to give generic answers unless they have context about your work. This section shows you what an AI needs to know to be helpful, and how to make that context persist between sessions. By the end of this section you will have an AI that already knows your research, your methods and your goals, plus five experiments to try with it.

Build good habits for working with AI

How you work with an AI affects the result as much as what you ask for. The habits in this section apply to any task and any AI tool. By the end of this section you will have seven habits that get you better results, while the thinking and the decisions stay yours.

Learn to work agentically

In a chat, you direct every step, so the AI saves you time only while you are there. This section shows you how to hand over a whole workflow, and how to know whether you can trust the result. By the end of this section you will have a tested skill that does part of your work the way you would, and an agent that reports on your field every week.

Find the edge of Claude's evolving capabilities

AI capabilities are advancing rapidly. To stay AI-literate, you will need to keep adapting, keep an experimental mindset, and think bigger about what is possible. By the end of this section you will have a first-hand sense of how far AI can go today, and a more ambitious version of one of your own ideas.

Set benchmarks for the progress that matters to you

New models come out often, and their public scores say little about your own work. This section gives you a repeatable way to measure whether AI is getting better at the tasks you care about, and to decide in advance what you will do when it is. By the end of this section you will have your own benchmark, so when a new model comes out you can tell in minutes whether it is better at your work.

  • Lesson 38: Run it twice (3 min)

    Claude doesn’t give exactly the same answer twice, so one run of a benchmark is like a single measurement. You need a replicate.

    In this exercise you will run your benchmark twice and see how much the result varies when nothing has changed.

    Try it in Claude

    1. Start a new chat, so that nothing you said earlier affects the result. If memory is on, turn it off for this chat only before you send your first message (see how in the Help Center). Then run your benchmark with this prompt. You should get a table of five items, each marked pass or fail, with no questions first.

       Run my benchmark.

    2. Start a second new chat, so that Claude can’t reread its first answers. Again, if memory is on, turn it off for this chat only before you send your first message. Send the same prompt.

    3. Compare the two tables. Nothing changed between the runs, so any item whose result changed is noise. Keep both tables. They are your baseline for the next time a new model comes out.
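With five items you can compare the tables by eye, but if you prefer to keep your baseline in a script, here is a minimal sketch of the comparison step. It assumes you copy each table into a dictionary that maps an item to True (pass) or False (fail). The function name, the item names and the results are hypothetical placeholders, not real benchmark output.

```python
def changed_items(run_a, run_b):
    """Return the items whose pass/fail mark differs between two runs."""
    # The comparison only makes sense if both runs cover the same items.
    if run_a.keys() != run_b.keys():
        raise ValueError("Both runs must cover the same items")
    return [item for item in run_a if run_a[item] != run_b[item]]


# Hypothetical placeholder results: True = pass, False = fail.
run_1 = {"task 1": True, "task 2": True, "task 3": False,
         "task 4": True, "task 5": False}
run_2 = {"task 1": True, "task 2": False, "task 3": False,
         "task 4": True, "task 5": False}

# Nothing changed between the runs, so every item listed here is noise.
print(changed_items(run_1, run_2))  # ['task 2']
```

Listing the items by name, rather than only counting them, tells you which of your tasks to treat with caution when a new model appears to pass them.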

    Key takeaway

    Before you believe a change in any AI result, run the same test twice. A gain that is no bigger than the difference between those two runs is not a gain.
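One way to write this rule down is sketched here, under two assumptions that are not part of the lesson: the difference between the two runs is counted as the number of items that flipped, and the gain is the new model’s passes minus the average passes of the two baseline runs. The function name and all results are hypothetical.

```python
def is_real_gain(baseline_1, baseline_2, new_run):
    """Return True only if the gain is bigger than the run-to-run noise.

    Each argument is a list of pass/fail marks in the same item order.
    """
    if not len(baseline_1) == len(baseline_2) == len(new_run):
        raise ValueError("All runs must have the same number of items")

    # Assumption: noise is the number of items that flipped between runs.
    noise = sum(a != b for a, b in zip(baseline_1, baseline_2))

    # Assumption: gain is measured against the mean of the two baselines.
    gain = sum(new_run) - (sum(baseline_1) + sum(baseline_2)) / 2

    # A gain no bigger than the noise does not count.
    return gain > noise


# Hypothetical placeholder results: 3 passes, then 2 passes, one item flipped.
old_1 = [True, True, False, True, False]
old_2 = [True, False, False, True, False]

# 3 passes: gain 0.5, noise 1.
print(is_real_gain(old_1, old_2, [True, True, False, True, False]))  # False
# 4 passes: gain 1.5, noise 1.
print(is_real_gain(old_1, old_2, [True, True, True, True, False]))  # True
```

Counting flipped items matters because totals can hide noise: if one item goes from pass to fail and another from fail to pass, both runs have the same score. Two runs give only a rough estimate, so zero flips does not prove there is no noise.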
