AI Fluency for Scientists (beta)

A structured program that teaches you how to approach your work in an AI-fluent way.

40 lessons · 3 hr · No completion badge

What you’ll learn

By the end of this course, you’ll be able to:

  • Get help analyzing sensitive data without sharing the data
  • Ask for answers you can check, with the code, assumptions and sources shown
  • Hand off a whole workflow, and test whether you can trust the result

Each lesson takes 2 to 7 minutes, and most of them are hands-on exercises in Claude.

What you will build

  • A workspace where Claude already knows your research, so you stop explaining it
  • An agent that finds the new papers in your field and reports to you every week
  • A five-task benchmark that shows whether a new model is better at your work

Who this course is for

Working scientists in the life sciences: bench, computational or clinical. No AI experience needed.

Lay the groundwork

Before you give an AI your work, plan how you will collaborate with it and decide what data you are comfortable sharing. By the end of this section you will understand several approaches to collaborating with AI, and you will have rules for what you share.

Give AI the context and goals it needs

AIs tend to give generic answers unless they have context about your work. This section shows you what an AI needs to know to be helpful, and how to make that context persist between sessions. By the end of this section you will have an AI that already knows your research, your methods and your goals, plus five experiments to try with it.

Build good habits for working with AI

How you work with an AI affects the result as much as what you ask for. These habits apply to any task and any AI tool, and they keep you in control of your work and your decisions. By the end of this section you will have seven habits that get you better results from any AI tool, while the thinking and the decisions stay yours.

Learn to work agentically

In a chat, you direct every step, so the AI saves you time only while you are there. This section shows you how to hand over a whole workflow, and how to know whether you can trust the result. By the end of this section you will have a tested skill that does part of your work the way you would, and an agent that reports on your field every week.

  • Lesson 25: Scope a skill for your own work (5 min)

    A skill is a set of written instructions that Claude opens when a job matches it. Scoping one is a bit of an art. A well-scoped skill is three things:

    • Useful. It does something you need, and need often.
    • A good use of what AI can do. It plays to the AI’s strengths, such as reading, sorting, reshaping and drafting.
    • Verifiable. You can check whether the result is right.

    In this exercise you will scope a skill for your own work, ask Claude to write it, and trim its instructions.

    Try it in Claude

    Examples of well-scoped skills

    A skill can cover one step, or several steps that belong together.

    • Run clean-up. Turn this plate-reader export into a table with the columns well, sample, replicate and value. Flag any replicate that differs from the others by more than 20%, and add one summary row per sample. Change no values, and list any rows you couldn’t place.
      Why it is well scoped: You need it after every run. Reshaping and flagging is slow for you and quick for an AI. You can spot-check the values against the export.

    • Bench sheet. From this protocol and my number of samples, give the volume of each reagent with 10% extra, and show the arithmetic.
      Why it is well scoped: You need it before every experiment. An AI can read a protocol and scale it. The arithmetic is shown, so you can check each line.

    • Reviewer comments. Split this decision letter into a table with one comment per row, word for word, numbered R1.1, R1.2 and so on. Group the comments that ask for the same thing, and mark each one as new analysis, a text change or a rebuttal. Leave an empty column for my response.
      Why it is well scoped: Every revision starts this way. An AI is good at sorting long text. The comments are word for word, so you can check them against the letter.

    • Methods paragraph. Turn these bench notes into the methods paragraph for this one assay. Use only what is written, and list what is missing.
      Why it is well scoped: You write one for every assay. An AI drafts well from notes. It uses only what is written, so you can check it against your notes.

    • Action list. From these meeting notes, list each action, its owner and its due date. Write “unassigned” rather than guess.
      Why it is well scoped: You need it after every meeting. An AI is good at pulling items out of messy notes. You were in the room, so you can tell what is missing.

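
    The run clean-up and bench sheet skills both follow numeric rules, so you can check their output with a few lines of code. Here is a minimal sketch. It assumes that “differs from the others” means “differs from the median of that sample’s replicates”. The function names, wells, reagents and numbers are all made up for illustration.

```python
from collections import defaultdict
from statistics import median


def flag_replicates(rows, tolerance=0.20):
    """Return wells that differ from their sample's median by more than tolerance."""
    by_sample = defaultdict(list)
    for row in rows:
        by_sample[row["sample"]].append(row["value"])

    flagged = []
    for row in rows:
        # Assumption: compare each value with the median of its sample's replicates.
        centre = median(by_sample[row["sample"]])
        if abs(row["value"] - centre) > tolerance * abs(centre):
            flagged.append(row["well"])
    return flagged


def scale_reagents(per_sample_ul, n_samples, extra=0.10):
    """Return total volumes: per-sample volume x samples x (1 + extra)."""
    return {
        name: round(volume * n_samples * (1 + extra), 2)
        for name, volume in per_sample_ul.items()
    }


# Hypothetical plate-reader rows, not real data.
rows = [
    {"well": "A1", "sample": "S1", "replicate": 1, "value": 1.00},
    {"well": "A2", "sample": "S1", "replicate": 2, "value": 1.05},
    {"well": "A3", "sample": "S1", "replicate": 3, "value": 1.60},
]
print(flag_replicates(rows))  # ['A3']

# Hypothetical per-sample volumes in microlitres, scaled to 24 samples.
print(scale_reagents({"buffer": 12.5, "enzyme": 0.5}, 24))
# {'buffer': 330.0, 'enzyme': 13.2}
```

    The choice of rule matters. Comparing each value with the mean of the other replicates would also flag A1, because the high value in A3 pulls that mean up. Settling details like this is part of making a skill verifiable.
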
    1. Now think about your own work. What is a skill you might try? If you need ideas, think of the jobs you repeat most often, or look at your “workflow steps” file.

    Describe what you want

    A sentence or two is enough.

    There are two ways to make a skill. You can tell Claude what you want upfront, or you can do the work first and then ask Claude to turn what you did into a skill. For now, ask Claude upfront.

    2. Go to your course chat and ask Claude to help you scope the skill. Claude’s answer is advice, and you know your work better than it does. Push back where you disagree.

    I want to make a skill. Here is what I want it to do: [the skill you want]

    Help me scope it, so that it is useful, a good use of what you can do, and verifiable. Don't make the skill yet.

    3. Ask Claude to write the skill, then read the instructions. Cut anything confusing or unnecessary. Then tell Claude to save the skill, and give it a name you will remember. If Claude can’t save skills for you, ask it for a step-by-step guide to saving one yourself.

    In the same chat:

    Now write the skill. Show me the markdown instructions before you save it.

    4. Optional: give your skill a trigger. A trigger is a slash command or a short phrase that runs the skill whenever you want it.

    In the same chat:

    Give this skill a short trigger, such as a slash command or a phrase, so that I can run it whenever I want. Tell me exactly what to type.
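
    To give you a sense of what to expect, here is one possible set of instructions for the action list skill after trimming. It is a sketch, assuming a markdown file with a short name and description at the top. The name and the trigger phrase are hypothetical, and what Claude writes for you may be laid out differently.

```markdown
---
name: action-list
description: Lists actions, owners and due dates from meeting notes. Use when the user shares meeting notes or types "action list".
---

<!-- Hypothetical example: the name, trigger phrase and layout are assumptions. -->

# Action list

1. Read the meeting notes the user provides.
2. Make a table with the columns action, owner and due date, one action per row.
3. If the notes do not give an owner or a due date, write "unassigned". Do not guess.
```

    Each line tells Claude either when to use the skill or what to do. A line that does neither is a good candidate to cut.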

    Key takeaway

    Scoping a skill is a bit of an art. Aim for a skill that is useful, a good use of what AI can do, and verifiable. Then read its instructions, and cut anything confusing or unnecessary.

Find the edge of Claude's evolving capabilities

AI capabilities are advancing rapidly. To stay AI-fluent, you’ll need to keep adapting, keep an experimental mindset, and learn to think bigger about what’s possible. By the end of this section you will have a first-hand sense of how far AI can go today, and a more ambitious version of one of your own ideas.

Set benchmarks for the progress that matters to you

New models come out often, and their public scores say little about your own work. This section gives you a repeatable way to measure whether AI is getting better at the tasks you care about, and to decide in advance what you will do when it is. By the end of this section you will have your own benchmark, so when a new model comes out you can tell in minutes whether it is better at your work.
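
One simple way to decide in advance is to write the rule down before you see any results. This is a minimal sketch, not the course’s own method. It assumes you grade each of five tasks as pass or fail yourself, and that you switch models only if the new one gains a task and loses none. The task names and grades are hypothetical.

```python
def compare_models(current, candidate):
    """Compare pass/fail grades for two models on the same tasks."""
    gained = sorted(task for task in current if candidate[task] and not current[task])
    lost = sorted(task for task in current if current[task] and not candidate[task])
    # Assumed rule, fixed before testing: at least one gain and no losses.
    return {"gained": gained, "lost": lost, "switch": bool(gained) and not lost}


# Hypothetical grades, not real results.
current = {"clean-up": True, "bench": True, "reviews": False, "methods": False, "actions": True}
candidate = {"clean-up": True, "bench": True, "reviews": True, "methods": False, "actions": True}

print(compare_models(current, candidate))
# {'gained': ['reviews'], 'lost': [], 'switch': True}
```

Listing gains and losses by task, rather than reporting one total, shows you when a new model gets worse at something you rely on.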