AI Fluency for Scientists (beta)

A structured program that teaches you how to approach your work in an AI-fluent way.

40 lessons · 3 hr · No completion badge

What you’ll learn

By the end of this course, you’ll be able to:

  • Get help analyzing sensitive data without sharing the data
  • Ask for answers you can check, with the code, assumptions and sources shown
  • Hand off a whole workflow, and test whether you can trust the result

Each lesson takes 2 to 7 minutes, and most of them are hands-on exercises in Claude.

What you will build

  • A workspace where Claude already knows your research, so you stop explaining it
  • An agent that finds the new papers in your field and reports to you every week
  • A five-task benchmark that shows whether a new model is better at your work

Who this course is for

Working scientists in the life sciences: bench, computational or clinical. No AI experience needed.

Lay the groundwork

Before you give an AI your work, plan how you will collaborate with it and decide what data you feel comfortable sharing. By the end of this section you will understand different approaches to collaborating with AI, and you will have rules for what you share.
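
One possible sharing rule is to describe the shape of your data and keep the values to yourself. Here is a minimal sketch of that idea, assuming your data is a CSV file. The function names, the column names and the sample rows are all hypothetical and not part of the course.

```python
import csv
import io


def is_number(value):
    """Return True if the text can be read as a number."""
    try:
        float(value)
    except ValueError:
        return False
    return True


def describe_columns(csv_text):
    """Hypothetical helper: map each column name to a rough type, with no cell values."""
    reader = csv.DictReader(io.StringIO(csv_text))
    rows = list(reader)
    summary = {}
    for column in reader.fieldnames:
        # Skip blank cells so a missing value does not change the inferred type.
        values = [row[column] for row in rows if row[column]]
        if not values:
            summary[column] = "empty"
        elif all(is_number(value) for value in values):
            summary[column] = "number"
        else:
            summary[column] = "text"
    return summary


# Made-up rows standing in for a sensitive file that stays on your machine.
SAMPLE = "patient_id,age,response\nP001,54,partial\nP002,61,complete\n"

print(describe_columns(SAMPLE))
# {'patient_id': 'text', 'age': 'number', 'response': 'text'}
```

You could paste that summary into a chat, ask for analysis code, and run the code yourself on the real file. Read the column names first, since they can be sensitive too.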

  • Lesson 2: See how scientists are using AI (3 min)

    The ways scientists use AI cluster around a few kinds of work. In Anthropic’s report on how researchers use Claude, four of them make up about 80% of research sessions: coming up with ideas, gathering data, analyzing data, and writing.

    Within each one, AI does some things and the scientist still does others. The work passes back and forth.

    How scientists collaborate with AI across four types of work

    Who does what in each kind of work

    Coming up with ideas: 4% of research sessions on Claude.

    1. You: Notice a gap or a surprising result
    2. AI: Suggests possible explanations
    3. You: Drop the weak ones and add what only you know
    4. AI: Argues against your favorite
    5. You: Choose the question worth pursuing

    The percentage is this kind of work’s share of research sessions on Claude, from the report. The turns are examples, not data from the report.

    Try it in Claude

    1. Open claude.ai and start a new chat. Ask Claude to show you the same four uses in your own field.

    My field is [your field]. I am thinking about using AI for four types of work: coming up with ideas, gathering data, analyzing data, and writing.

    For each one, pick a real task from my field. Here in this chat, make me a simple but granular diagram of the workflow. Suggest who does each step: me, or the AI, and label the step with what is getting done.

    2. Look at who does what. Find one turn that Claude assigned to the AI that you would keep for yourself, and one turn it assigned to you that you would be happy to hand over. There is no right answer.

    Key takeaway

    Scientists use AI for a few kinds of work: ideas, data gathering, analysis and writing. In each one, AI does some of the work and you still do some. You decide which is which.

Give AI the context and goals it needs

AIs tend to give generic answers unless they have context about your work. This section shows you what an AI needs to know to be helpful, and how to make that context persist between sessions. By the end of this section you will have an AI that already knows your research, your methods and your goals, plus five experiments to try with it.

Build good habits for working with AI

How you work with an AI affects the result as much as what you ask for. These habits apply to any task and any AI tool, and they keep you in control of your work and your decisions. By the end of this section you will have seven habits that get you better results from any AI tool, while the thinking and the decisions stay yours.

Learn to work agentically

In a chat, you direct every step, so the AI saves you time only while you are there. This section shows you how to hand over a whole workflow, and how to know whether you can trust the result. By the end of this section you will have a tested skill that does part of your work the way you would, and an agent that reports on your field every week.
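
One simple way to test a workflow you have handed over is to run it on cases where you already know the answer. This is a minimal sketch of that check, assuming the workflow can be called like a function. The log2 fold change step, the function names, the cases and the tolerance are hypothetical stand-ins for your own work.

```python
import math


def workflow(treated, control):
    """Hypothetical stand-in for the step you handed over: log2 fold change."""
    return math.log2(treated / control)


# Made-up cases: (inputs, answer you worked out yourself beforehand).
KNOWN_CASES = [
    ((200.0, 100.0), 1.0),
    ((50.0, 100.0), -1.0),
    ((100.0, 100.0), 0.0),
]


def find_mismatches(run, cases, tolerance=1e-6):
    """Return (inputs, expected, actual) for each case where run() disagrees with you."""
    mismatches = []
    for inputs, expected in cases:
        actual = run(*inputs)
        # The tolerance is an assumption; set it to what matters in your analysis.
        if not math.isclose(actual, expected, abs_tol=tolerance):
            mismatches.append((inputs, expected, actual))
    return mismatches


print(find_mismatches(workflow, KNOWN_CASES))  # []
```

An empty list means only that the workflow matched you on these cases, so include the awkward ones as well as the easy ones.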

Find the edge of Claude’s evolving capabilities

AI capabilities are advancing rapidly. To stay AI-fluent, you’ll need to keep adapting, keep experimenting, and think bigger about what’s possible. By the end of this section you will have a first-hand sense of how far AI can go today, and a more ambitious version of one of your own ideas.

Set benchmarks for the progress that matters to you

New models come out often, and their public scores say little about your own work. This section gives you a repeatable way to measure whether AI is getting better at the tasks you care about, and to decide in advance what you will do when it is. By the end of this section you will have your own benchmark, so when a new model comes out you can tell in minutes whether it is better at your work.
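
Here is a minimal sketch of how such a benchmark could be scored, assuming you grade each model’s answers yourself on a 0 to 2 scale. The task names, the scores, the scale and the rule for switching are all hypothetical, not the course’s method or real results.

```python
# Hypothetical tasks; replace them with five from your own work.
TASKS = ["summarize paper", "review protocol", "write analysis code",
         "interpret figure", "draft methods"]

# Assumed rule, fixed before you see any new scores: switch only if the
# total rises by at least this much and no single task gets worse.
SWITCH_MARGIN = 2


def compare(current, candidate, margin=SWITCH_MARGIN):
    """Compare two sets of scores and apply the rule you set in advance."""
    gain = sum(candidate[task] - current[task] for task in TASKS)
    regressions = [task for task in TASKS if candidate[task] < current[task]]
    return {
        "gain": gain,
        "regressions": regressions,
        "switch": gain >= margin and not regressions,
    }


# Made-up scores: 0 = unusable, 1 = needs fixing, 2 = usable as is.
current_model = dict(zip(TASKS, [1, 1, 2, 0, 1]))
new_model = dict(zip(TASKS, [2, 1, 2, 1, 1]))

print(compare(current_model, new_model))
# {'gain': 2, 'regressions': [], 'switch': True}
```

Writing the rule down first keeps a few impressive answers from changing your standard after the fact. Listing regressions separately shows when a higher total hides a task that got worse.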