AI Fluency for Scientists (beta)

A structured program that teaches you how to approach your work in an AI-fluent way.

40 lessons · 3 hr · No completion badge

What you’ll learn

By the end of this course, you’ll be able to:

  • Get help analyzing sensitive data without sharing the data
  • Ask for answers you can check, with the code, assumptions and sources shown
  • Hand off a whole workflow, and test whether you can trust the result

Each lesson takes 2 to 7 minutes, and most of them are hands-on exercises in Claude.

What you will build

  • A workspace where Claude already knows your research, so you stop explaining it
  • An agent that finds the new papers in your field and reports to you every week
  • A five-task benchmark that shows whether a new model is better at your work

Who this course is for

Working scientists in the life sciences: bench, computational or clinical. No AI experience needed.

Lay the groundwork

Before you give an AI your work, plan how you will collaborate with it and decide what data you are comfortable sharing. By the end of this section you will understand different approaches to collaborating with AI, and you will have your own rules for what to share.
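
One possible sharing rule is "describe the table, never paste its values." Here is a minimal sketch of that rule, assuming your data is a CSV file with a header row. The function names and the sample data are made up for illustration and are not part of the course.

```python
import csv
import io


def is_number(value: str) -> bool:
    """Return True if the text parses as a number."""
    try:
        float(value)
    except ValueError:
        return False
    return True


def describe_columns(csv_text: str) -> str:
    """Hypothetical helper: summarize a table's structure, with no cell values."""
    reader = csv.DictReader(io.StringIO(csv_text))
    rows = list(reader)
    lines = [f"{len(rows)} rows"]
    for name in reader.fieldnames or []:
        # Empty cells count as missing and are left out of the type check.
        values = [row[name] for row in rows if row[name]]
        kind = "numeric" if values and all(map(is_number, values)) else "text"
        lines.append(f"{name}: {kind}, {len(rows) - len(values)} missing")
    return "\n".join(lines)


# Made-up data, for illustration only.
sample = "subject_id,dose_mg,outcome\nS01,5,improved\nS02,,stable\n"
summary = describe_columns(sample)
print(summary)
```

You could share the summary, ask the AI for analysis code, and run that code on your own machine. Column names and counts can still be sensitive, so check them against your rules first.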

Give AI the context and goals it needs

AIs tend to give generic answers unless they have context about your work. This section shows you what an AI needs to know to be helpful, and how to make that context persist between sessions. By the end of this section you will have an AI that already knows your research, your methods and your goals, plus five experiments to try with it.

  • Lesson 8: Set a clear goal for you and for the AI (5 min)

    State both your own goal and the goal you are setting for the AI, and you are more likely to get the kind of help you are looking for.

    Try it in Claude

    How you frame your goal changes how the AI approaches the problem. Ask the same question with three different goals, and compare the answers you receive.

    1. Open claude.ai in three browser tabs. Paste each of the prompts below into a different chat, replacing the bracketed text with your own details.

    Tab 1:

    I'm a [your role] and my work focuses on [your research area]. My goal is to learn more about how AI works. Your goal is to make me a step-by-step plan.

    Tab 2:

    I'm a [your role] and my work focuses on [your research area]. My goal is to accelerate my work using AI. Your goal is to make me a step-by-step plan.

    Tab 3:

    I'm a [your role] and my work focuses on [your research area]. My goal is to improve the quality of my work using AI. Your goal is to make me a step-by-step plan.

    1. In Tab 3, change Claude’s goal. You can refine your goal over the course of conversation as you develop your point of view on what will be most helpful. Paste the below prompt into Tab 3. Your own goal stays the same, while your goal for what you want from Claude changes.

    Paste this into Tab 3:

    Actually, your goal is to give me a list of five experiments I can try to use AI to improve the quality of my work, with a clear hypothesis for each.

    Base them on what I want from AI: [what you want AI to help with, and what you will keep]

    1. Rename the Tab 3 conversation AI Fluency course chat. You will use this chat for most of the course. Claude reads the whole chat each time, so it will keep track of your work and your five experiments. If the chat gets very long, Claude works from a summary of the earlier parts. Pin it in your Claude sidebar so it’s easy to find. If you’re not sure how to do that, ask Claude.

    Key takeaway

    If you feel like you are going around in circles with AI, take some time to reflect on your goals. Make sure they are the right ones.
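
The three-tab exercise works like a controlled comparison: only your goal changes between prompts. If you prefer to generate the prompts rather than edit each one by hand, here is a minimal sketch. The wording comes from the lesson; the function name, role and research area are placeholders to swap for your own.

```python
# Everything except {goal} is identical across the three prompts.
TEMPLATE = (
    "I'm a {role} and my work focuses on {area}. "
    "My goal is to {goal}. "
    "Your goal is to make me a step-by-step plan."
)

GOALS = [
    "learn more about how AI works",
    "accelerate my work using AI",
    "improve the quality of my work using AI",
]


def build_prompts(role: str, area: str) -> dict:
    """Hypothetical helper: return one prompt per browser tab."""
    return {
        f"Tab {number}": TEMPLATE.format(role=role, area=area, goal=goal)
        for number, goal in enumerate(GOALS, start=1)
    }


# Placeholder role and research area.
prompts = build_prompts("cell biologist", "autophagy")
for tab, prompt in prompts.items():
    print(f"{tab}:\n{prompt}\n")
```

Answers also vary from one run to the next, so look for differences in approach rather than in wording.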

Build good habits for working with AI

How you work with an AI affects the result as much as what you ask for. These habits apply to any task and any AI tool, and they keep you in control of your work and your decisions. By the end of this section you will have seven habits that get you better results from any AI tool, while the thinking and the decisions stay yours.

Learn to work agentically

In a chat, you direct every step, so the AI saves you time only while you are there. This section shows you how to hand over a whole workflow, and how to know whether you can trust the result. By the end of this section you will have a tested skill that does part of your work the way you would, and an agent that reports on your field every week.

Find the edge of Claude's evolving capabilities

AI capabilities are advancing rapidly. To stay AI-fluent, you'll need to keep adapting, keep an experimental mindset, and learn to think bigger about what's possible. By the end of this section you will have a first-hand sense of how far AI can go today, and a more ambitious version of one of your own ideas.

Set benchmarks for the progress that matters to you

New models come out often, and their public scores say little about your own work. This section gives you a repeatable way to measure whether AI is getting better at the tasks you care about, and to decide in advance what you will do when it is. By the end of this section you will have your own benchmark, so when a new model comes out you can tell in minutes whether it is better at your work.
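
One way to record such a benchmark is sketched below, assuming you grade each of five tasks yourself as pass or fail. The task names, grades and switching rule are all made up for illustration; the course may score its benchmark differently.

```python
# Hypothetical tasks: replace them with five from your own work.
TASKS = ["summarize paper", "debug script", "pick test", "draft methods", "plan controls"]

# Hypothetical rule, fixed before testing: switch only if the new model
# passes at least this many extra tasks and fails none the current one passes.
MIN_NEW_PASSES = 1


def compare(current: dict, new: dict) -> dict:
    """List the tasks gained and lost, then apply the rule set in advance."""
    gained = [task for task in TASKS if new[task] and not current[task]]
    lost = [task for task in TASKS if current[task] and not new[task]]
    switch = len(gained) >= MIN_NEW_PASSES and not lost
    return {"gained": gained, "lost": lost, "switch": switch}


# Made-up grades (True = pass), in the same order as TASKS.
current_model = dict(zip(TASKS, [True, True, False, True, False]))
new_model = dict(zip(TASKS, [True, True, True, True, False]))

result = compare(current_model, new_model)
print(result)
```

Writing the rule down first keeps the result from shaping the decision after the fact. Five tasks is a small sample, so repeating each task a few times would give a steadier picture.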