AI Fluency for Scientists (beta)

A structured program that teaches you how to approach your work in an AI-fluent way.

40 lessons · 3 hr · No completion badge

What you’ll learn

By the end of this course, you’ll be able to:

  • Get help analyzing sensitive data without sharing the data
  • Ask for answers you can check, with the code, assumptions and sources shown
  • Hand off a whole workflow, and test whether you can trust the result

Each lesson takes 2 to 7 minutes, and most of them are hands-on exercises in Claude.

What you will build

  • A workspace where Claude already knows your research, so you stop explaining it
  • An agent that finds the new papers in your field and reports to you every week
  • A five-task benchmark that shows whether a new model is better at your work

Who this course is for

Working scientists in the life sciences: bench, computational or clinical. No AI experience needed.

Lay the groundwork

Before you give an AI your work, plan how you will collaborate with it and decide what data you are comfortable sharing. By the end of this section you will understand different approaches to collaborating with AI, and you will have rules for what you share.
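
One possible sharing rule is "describe the data, keep the values". The sketch below shows what that could look like, assuming your data is a CSV file with a header row. The function names and the sample table are hypothetical, and the course may teach a different approach.

```python
import csv
import io


def infer_type(values):
    """Hypothetical helper: label a column 'number', 'text' or 'empty'."""
    filled = [v for v in values if v.strip()]
    if not filled:
        return "empty"
    try:
        for v in filled:
            float(v)  # Raises ValueError on the first non-numeric value.
    except ValueError:
        return "text"
    return "number"


def describe_columns(csv_text):
    """Hypothetical helper: return column names and types, with no cell values."""
    reader = csv.DictReader(io.StringIO(csv_text))
    rows = list(reader)
    # Short rows yield None for missing cells, so treat those as empty strings.
    return {
        name: infer_type([row[name] or "" for row in rows])
        for name in reader.fieldnames
    }


# Assumption: an invented table standing in for sensitive data.
sample = "patient_id,dose_mg,outcome\nP01,5,responder\nP02,10,non-responder\n"
schema = describe_columns(sample)
print(schema)  # {'patient_id': 'text', 'dose_mg': 'number', 'outcome': 'text'}
```

You could share only this description, ask for analysis code, and run that code on the real file on your own machine. Column names can be revealing too, so read them before you paste them.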

  • Lesson 1: Set a daily reminder (2 min)

    Each module in this course takes 2 to 7 minutes. If you do one every weekday, you will finish all 40 in about eight weeks.

    The hard part is remembering to come back. In this exercise you will set a reminder, so you don’t have to rely on memory.

    Set it up

    1. Pick a time that you can keep. Choose 10 minutes that are usually quiet, such as with your first coffee or during an incubation.

    2. Choose how you want to be reminded. For the options with a prompt, open claude.ai, start a new chat and paste it in.

    This prompt sets up a scheduled task that sends you a nudge each weekday. Replace [a time of day] with the time you picked:

    Set up a scheduled task that runs every weekday at [a time of day] for the next eight weeks.

    Each time, remind me to do the next module of my course, AI Fluency for Scientists. Give me one short line of encouragement and this link: academy.claude.com/courses/ai-fluency-for-scientists

    Send it by email if you can. If you can't, tell me where I will see it.

    1. Check that it is set. Find the first reminder in your calendar, or under Scheduled in Claude’s sidebar. If you miss a day, pick up where you left off.

    Key takeaway

    One short module a day adds up. Set the reminder once, and let it bring you back.
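
If you prefer a calendar reminder, the same schedule (40 lessons at 5 per week, so 8 weeks) can be written as an iCalendar (.ics) event. This is a minimal sketch, not part of the course materials. The function name, the product identifier and the start date and time are assumptions, so change them to suit you.

```python
import uuid
from datetime import datetime, timezone

LESSONS = 40
LINK = "academy.claude.com/courses/ai-fluency-for-scientists"


def reminder_ics(start):
    """Hypothetical helper: build a 10-minute event that repeats every weekday.

    `start` should fall on a weekday so that it matches the recurrence rule.
    """
    stamp = datetime.now(timezone.utc).strftime("%Y%m%dT%H%M%SZ")
    lines = [
        "BEGIN:VCALENDAR",
        "VERSION:2.0",
        "PRODID:-//example//course-reminder//EN",  # Assumption: placeholder ID.
        "BEGIN:VEVENT",
        f"UID:{uuid.uuid4()}",
        f"DTSTAMP:{stamp}",
        # No time zone suffix, so the time is read as your local time.
        f"DTSTART:{start.strftime('%Y%m%dT%H%M%S')}",
        "DURATION:PT10M",
        # Monday to Friday, stopping after one occurrence per lesson.
        f"RRULE:FREQ=WEEKLY;BYDAY=MO,TU,WE,TH,FR;COUNT={LESSONS}",
        "SUMMARY:Next module of AI Fluency for Scientists",
        f"DESCRIPTION:{LINK}",
        "BEGIN:VALARM",
        "ACTION:DISPLAY",
        "DESCRIPTION:Time for the next module",
        "TRIGGER:PT0S",  # Alert at the start time.
        "END:VALARM",
        "END:VEVENT",
        "END:VCALENDAR",
    ]
    return "\r\n".join(lines) + "\r\n"  # iCalendar lines end with CRLF.


# Assumption: start on Monday 5 January 2026 at 09:00.
ics = reminder_ics(datetime(2026, 1, 5, 9, 0))
print(ics)
```

Save the output as a file ending in .ics and import it into your calendar app.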

Give AI the context and goals it needs

AIs tend to give generic answers unless they have context about your work. This section shows you what an AI needs to know to be helpful, and how to make that context persist between sessions. By the end of this section you will have an AI that already knows your research, your methods and your goals, plus five experiments to try with it.

Build good habits for working with AI

How you work with an AI affects the result as much as what you ask for. The habits in this section apply to any task and any AI tool. By the end of this section you will have seven habits that get you better results, while the thinking and the decisions stay yours.

Learn to work agentically

In a chat, you direct every step, so the AI saves you time only while you are there. This section shows you how to hand over a whole workflow, and how to know whether you can trust the result. By the end of this section you will have a tested skill that does part of your work the way you would, and an agent that reports on your field every week.
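
One simple way to test a handed-off workflow is to run it on a few cases you have already worked out yourself and compare the answers. Here is a minimal sketch, assuming the workflow reports one number per sample. The function name, the 1% tolerance and all values are invented for illustration.

```python
import math


def find_mismatches(reported, verified, rel_tol=0.01):
    """Hypothetical helper: list samples that are missing or outside tolerance."""
    mismatches = []
    for sample, expected in verified.items():
        got = reported.get(sample)  # None if the workflow skipped this sample.
        if got is None or not math.isclose(got, expected, rel_tol=rel_tol):
            mismatches.append(sample)
    return mismatches


# Assumption: invented values, not real measurements.
verified = {"sample_A": 2.00, "sample_B": 0.50, "sample_C": 1.25}  # Your own results.
reported = {"sample_A": 2.01, "sample_B": 0.62}  # What the workflow returned.

flagged = find_mismatches(reported, verified)
print(flagged)  # ['sample_B', 'sample_C']
```

Keep the verified answers out of the workflow’s inputs. Otherwise a match only shows that it can copy them.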

Find the edge of Claude's evolving capabilities

AI capabilities are advancing rapidly. To stay AI fluent, you'll need to keep adapting, keep experimenting, and think bigger about what's possible. By the end of this section you will have a first-hand sense of how far AI can go today, and a more ambitious version of one of your own ideas.

Set benchmarks for the progress that matters to you

New models come out often, and their public scores say little about your own work. This section gives you a repeatable way to measure whether AI is getting better at the tasks you care about, and to decide in advance what you will do when it is. By the end of this section you will have your own benchmark, so when a new model comes out you can tell in minutes whether it is better at your work.
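
A personal benchmark can be as small as a fixed task list, a scoring scale and a decision rule that you write down before you test. The sketch below shows one way the comparison could work for five tasks. The task names, the 0 to 2 scale, the switching rule and the scores are all assumptions, not the course’s method or real results.

```python
# Assumption: five hypothetical tasks, each scored by you from 0 (unusable) to 2 (usable as is).
TASKS = ["protocol", "stats_plan", "lit_summary", "figure_code", "methods_edit"]
SWITCH_MARGIN = 2  # Assumption: minimum total gain, fixed before any testing.


def decide(current, new):
    """Hypothetical rule: switch only on a large enough gain with no task getting worse."""
    gain = sum(new[task] - current[task] for task in TASKS)
    regressions = [task for task in TASKS if new[task] < current[task]]
    verdict = "switch" if gain >= SWITCH_MARGIN and not regressions else "stay"
    return verdict, gain, regressions


# Invented scores, listed in the same order as TASKS.
current_model = dict(zip(TASKS, [1, 1, 2, 0, 2]))
new_model = dict(zip(TASKS, [2, 1, 2, 1, 2]))

result = decide(current_model, new_model)
print(result)  # ('switch', 2, [])
```

Checking for regressions as well as the total stops a gain on one task from hiding a loss on another. With only five tasks, treat a small difference as a reason to test again.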