AI Fluency for Scientists (beta)

A structured program that teaches you how to approach your work in an AI-fluent way.

40 lessons · 3 hr · No completion badge

What you’ll learn

By the end of this course, you’ll be able to:

  • Get help analyzing sensitive data without sharing the data
  • Ask for answers you can check, with the code, assumptions and sources shown
  • Hand off a whole workflow, and test whether you can trust the result

Each lesson takes 2 to 7 minutes, and most of them are hands-on exercises in Claude.

What you will build

  • A workspace where Claude already knows your research, so you stop explaining it
  • An agent that finds the new papers in your field and reports to you every week
  • A five-task benchmark that shows whether a new model is better at your work

Who this course is for

Working scientists in the life sciences: bench, computational or clinical. No AI experience needed.

Lay the groundwork

Before you give an AI your work, plan how you will collaborate with it and decide what data you are comfortable sharing. By the end of this section you will understand different approaches to collaborating with AI, and you will have your own rules for what to share.
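
One possible sharing rule is to show the AI the shape of a dataset but never its values. Here is a minimal sketch of that idea, assuming your data is a CSV file. The helper names and the sample table are made up for illustration.

```python
import csv
import io


def is_number(text: str) -> bool:
    """Return True if the text parses as a number."""
    try:
        float(text)
        return True
    except ValueError:
        return False


def describe_columns(csv_text: str) -> list[dict]:
    """Hypothetical helper: name, type and missing count per column, no cell values."""
    reader = csv.DictReader(io.StringIO(csv_text))
    rows = list(reader)
    summary = []
    for name in reader.fieldnames or []:
        values = [(row[name] or "").strip() for row in rows]
        present = [v for v in values if v]
        if not present:
            kind = "empty"
        elif all(is_number(v) for v in present):
            kind = "number"
        else:
            kind = "text"
        missing = len(values) - len(present)
        summary.append({"column": name, "type": kind, "missing": missing})
    return summary


# Made-up data (assumption): replace with your own file's contents, read locally.
sample = "sample_id,age,group\nS01,54,A\nS02,,B\nS03,61,A\n"
summary = describe_columns(sample)
for column in summary:
    print(column)
```

You could paste the printed summary into a chat, ask for analysis code, and run that code on your own machine. Read the column names first, since a name can reveal something too.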

Give AI the context and goals it needs

AIs tend to give generic answers unless they have context about your work. This section shows you what an AI needs to know to be helpful, and how to make that context persist between sessions. By the end of this section you will have an AI that already knows your research, your methods and your goals, plus five experiments to try with it.
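
One tool-independent way to picture persistent context is a short file that you write once and place in front of every new question. This is a sketch under that assumption, not the course’s own setup. The file name, helper names and example research details are all hypothetical.

```python
import tempfile
from pathlib import Path

# Made-up example context (assumption): replace with your own details.
CONTEXT = {
    "Research": "Drug resistance in a cultured cell line",
    "Methods": "Bulk RNA-seq and qPCR validation",
    "Goals": "Shortlist genes for follow-up experiments",
}


def save_context(path: Path, context: dict[str, str]) -> None:
    """Hypothetical helper: write the context once, one labeled line per item."""
    lines = [f"{label}: {text}" for label, text in context.items()]
    path.write_text("\n".join(lines), encoding="utf-8")


def build_prompt(path: Path, question: str) -> str:
    """Hypothetical helper: put the saved context in front of a new question."""
    return f"{path.read_text(encoding='utf-8')}\n\nQuestion: {question}"


# A temporary folder keeps the example tidy; in practice, keep the file.
with tempfile.TemporaryDirectory() as folder:
    context_file = Path(folder) / "my_research.txt"
    save_context(context_file, CONTEXT)
    prompt = build_prompt(context_file, "Which controls am I missing?")

print(prompt)
```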

Build good habits for working with AI

How you work with an AI affects the result as much as what you ask for. These habits apply to any task and any AI tool, and they keep you in control of your work and your decisions. By the end of this section you will have seven habits that get you better results from any AI tool, while the thinking and the decisions stay yours.

Learn to work agentically

In a chat, you direct every step, so the AI saves you time only while you are there. This section shows you how to hand over a whole workflow, and how to know whether you can trust the result. By the end of this section you will have a tested skill that does part of your work the way you would, and an agent that reports on your field every week.
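
A weekly report on your field needs at least two steps: search for recent papers, then skip the ones you have already seen. Here is a minimal sketch of those steps, assuming PubMed’s ESearch service as the source, which the course does not specify. The search term, helper names and IDs are placeholders.

```python
import json
from urllib.parse import urlencode
from urllib.request import urlopen

# Assumption: PubMed via the NCBI E-utilities ESearch endpoint.
ESEARCH = "https://eutils.ncbi.nlm.nih.gov/entrez/eutils/esearch.fcgi"


def weekly_search_url(term: str, days: int = 7) -> str:
    """Hypothetical helper: URL for records added to PubMed in the last `days` days."""
    params = {
        "db": "pubmed",
        "term": term,
        "datetype": "edat",  # date the record entered PubMed
        "reldate": days,
        "retmode": "json",
        "retmax": 100,
    }
    return f"{ESEARCH}?{urlencode(params)}"


def fetch_ids(url: str) -> list[str]:
    """Hypothetical helper: run the search (needs a network connection)."""
    with urlopen(url) as response:
        return json.load(response)["esearchresult"]["idlist"]


def unseen(ids: list[str], seen: set[str]) -> list[str]:
    """Hypothetical helper: keep only IDs not reported before, in search order."""
    return [paper_id for paper_id in ids if paper_id not in seen]


url = weekly_search_url("CRISPR screen")
# Placeholder IDs stand in for fetch_ids(url), so the example runs offline.
this_week = unseen(["id-1", "id-2", "id-3"], seen={"id-2"})
print(this_week)  # ['id-1', 'id-3']
```

Keeping the list of seen IDs also gives you a way to check the agent: a paper you know came out this week should appear in it.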

  • Lesson 26: Test your skill and make one improvement (5 min)

    A skill is a set of written instructions that Claude opens when a job matches it. It is rarely right the first time. To improve it, run it, judge the output yourself, and show Claude what better looks like.

    In this exercise you will run your skill, improve the output yourself, and ask Claude to change the skill’s instructions so that it does better next time.

    Try it in Claude

    1. Start a new chat, so that Claude has only the skill to go on. Before you send your first message, turn memory off for this chat only, if it’s on. See how in the Help Center. Run your skill on a made-up example, or on something of your own.

    Pick one

    Nothing to share.

    Make up a realistic input for my [name of your skill] skill and show it to me. Then use the skill on it.

    1. Improve the output yourself. Copy it into a document and edit it until it is the version you wanted. If it is already that good, run the skill on something harder.

    2. Give your version back to Claude, and ask what it would change in the skill.

    In the same chat:

    This is a better version of it:

    [your improved version]

    What would you change about the instructions in the skill in order to do this more reliably?

    1. Ask Claude to make the changes, then read the instructions again. Tell Claude about anything you would still make better. If Claude can’t change the skill itself, ask it for a step-by-step guide.

    In the same chat:

    Make those changes to the skill. Then show me the instructions.

    Key takeaway

    To improve a skill, run it, improve the output yourself, and show Claude your better version. Then ask what it would change in the instructions.
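
Before you hand your version back, it can help to see exactly what you changed, because each change hints at an instruction the skill may be missing. This is an optional sketch using Python’s difflib, not part of the exercise. The helper name and both texts are made up.

```python
import difflib


def show_changes(skill_output: str, improved: str) -> list[str]:
    """Hypothetical helper: unified diff from the skill's output to your version."""
    return list(
        difflib.unified_diff(
            skill_output.splitlines(),
            improved.splitlines(),
            fromfile="skill output",
            tofile="my version",
            lineterm="",
        )
    )


# Made-up texts (assumption): paste in your own two versions.
skill_output = "Figure 1. Cell growth.\nError bars are shown."
improved = "Figure 1. Cell growth.\nError bars show SD across biological replicates."

changes = show_changes(skill_output, improved)
# Apart from the headers, "-" marks removed lines and "+" marks added lines.
print("\n".join(changes))
```

In this made-up case, the change suggests a new instruction such as “always say what the error bars represent”.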

Find the edge of Claude's evolving capabilities

AI capabilities are advancing rapidly. To stay AI-fluent, you’ll need to adapt, keep experimenting, and learn to think bigger about what’s possible. By the end of this section you will have a first-hand sense of how far AI can go today, and a more ambitious version of one of your own ideas.

Set benchmarks for the progress that matters to you

New models come out often, and their public scores say little about your own work. This section gives you a repeatable way to measure whether AI is getting better at the tasks you care about, and to decide in advance what you will do when it is. By the end of this section you will have your own benchmark, so when a new model comes out you can tell in minutes whether it is better at your work.
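
A personal benchmark can be as small as five tasks and a rule you write down before testing. Here is a minimal sketch, assuming you grade each task yourself as pass or fail. The task names, the results and the switching rule are hypothetical.

```python
# Hypothetical tasks (assumption): replace with five from your own work.
TASKS = ["summarize paper", "write analysis code", "critique protocol",
         "draft methods", "check statistics"]

# Hypothetical rule, fixed in advance: switch only if the new model passes
# at least MIN_GAIN tasks the current one fails, and loses none it passes.
MIN_GAIN = 1


def compare(current: dict[str, bool], new: dict[str, bool]) -> dict:
    """Hypothetical helper: list gained and lost tasks, then apply the rule."""
    gained = [t for t in TASKS if new[t] and not current[t]]
    lost = [t for t in TASKS if current[t] and not new[t]]
    switch = len(gained) >= MIN_GAIN and not lost
    return {"gained": gained, "lost": lost, "switch": switch}


# Made-up grades, in the same order as TASKS.
current_model = dict(zip(TASKS, [True, True, False, True, False]))
new_model = dict(zip(TASKS, [True, True, True, True, False]))

result = compare(current_model, new_model)
print(result)  # {'gained': ['critique protocol'], 'lost': [], 'switch': True}
```

Comparing task by task, not just by total score, shows when a new model gains in one place and slips in another. Because answers can vary between runs, it may be worth repeating a task before you trust a one-task difference.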