AI Fluency for Scientists (beta)

A structured program that teaches you how to approach your work in an AI-fluent way.

40 lessons · 3 hr · No completion badge

What you’ll learn

By the end of this course, you’ll be able to:

  • Get help analyzing sensitive data without sharing the data
  • Ask for answers you can check, with the code, assumptions and sources shown
  • Hand off a whole workflow, and test whether you can trust the result

Each lesson takes 2 to 7 minutes, and most of them are hands-on exercises in Claude.

What you will build

  • A workspace where Claude already knows your research, so you stop explaining it
  • An agent that finds the new papers in your field and reports to you every week
  • A five-task benchmark that shows whether a new model is better at your work

Who this course is for

Working scientists in the life sciences: bench, computational or clinical. No AI experience needed.

Lay the groundwork

Before you give an AI your work, plan how you will collaborate with it and decide what data you are comfortable sharing. By the end of this section you will understand different approaches to collaborating with AI, and you will have your own rules for what to share.

Give AI the context and goals it needs

AIs tend to give generic answers unless they have context about your work. This section shows you what an AI needs to know to be helpful, and how to make that context persist between sessions. By the end of this section you will have an AI that already knows your research, your methods and your goals, plus five experiments to try with it.

Build good habits for working with AI

How you work with an AI affects the result as much as what you ask for. These habits apply to any task and any AI tool, and they keep you in control of your work and your decisions. By the end of this section you will have seven habits that get you better results from any AI tool, while the thinking and the decisions stay yours.

Learn to work agentically

In a chat, you direct every step, so the AI saves you time only while you are there. This section shows you how to hand over a whole workflow, and how to know whether you can trust the result. By the end of this section you will have a tested skill that does part of your work the way you would, and an agent that reports on your field every week.

Find the edge of Claude's evolving capabilities

AI capabilities are advancing rapidly. To stay AI-fluent, you'll need to adapt as they change, keep an experimental mindset, and learn to think bigger about what's possible. By the end of this section you will have a first-hand sense of how far AI can go today, and a more ambitious version of one of your own ideas.

  • 32. Think more ambitiously: level up your ideas (2 min)

    You can use AI to make an idea more ambitious, not only to carry it out faster.

    In this exercise you will ask Claude to take one of your experiments and show you three ways to think more ambitiously about it. Then you will give Claude your feedback on its ideas, as you would to a colleague.

    Try it in Claude

    1. Go to your course chat and send Claude this prompt:

    Pick one of my experiments from my folder and walk me through how I can think more ambitiously here.

    Give me three versions, each ambitious in a different way:
    - Altitude: what outcome is this really for, and what would going after that outcome directly look like?
    - Depth: what would the most thorough version look like, done as the best person in the world would do it?
    - Range: which other fields' methods would change what's possible here?

    1. Read Claude’s response. Imagine that someone you work with suggested these ideas to you. What feedback would you give them? What would you push back on? What do you like? Give that feedback to Claude, then see what it says.

    Key takeaway

    When AI makes the work faster, doing the same project sooner is only one option. Ask also for a version that goes after the larger outcome (altitude), one that does the work more thoroughly (depth), and one that borrows methods from other fields (range).

Set benchmarks for the progress that matters to you

New models come out often, and their public scores say little about your own work. This section gives you a repeatable way to measure whether AI is getting better at the tasks you care about, and to decide in advance what you will do when it is. By the end of this section you will have your own benchmark, so when a new model comes out you can tell in minutes whether it is better at your work.
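
If you like to script things, here is a minimal sketch of what a five-task benchmark could look like, assuming each task has a short answer you can check automatically and that you paste each model's replies in by hand. The tasks, the sample answers, the function names and the switching rule are all hypothetical, chosen for illustration rather than taken from the course.

```python
import math


def equals(expected):
    """Pass when the reply matches the expected text, ignoring case and outer spaces."""
    return lambda reply: reply.strip().upper() == expected.upper()


def close_to(expected, rel_tol=0.01):
    """Pass when the reply is a number within rel_tol (1% by default) of expected."""
    def check(reply):
        try:
            return math.isclose(float(reply), expected, rel_tol=rel_tol)
        except ValueError:
            return False  # a non-numeric reply counts as a fail
    return check


# Hypothetical tasks: name -> (prompt you give every model, check on its reply).
TASKS = {
    "revcomp": ("Reverse complement of ATGCC?", equals("GGCAT")),
    "dilution": ("mL of 100 mM stock for 10 mL at 1 mM?", close_to(0.1)),
    "gc": ("GC percentage of ATGCGC?", close_to(100 * 4 / 6)),
    "bonferroni": ("Bonferroni threshold, alpha 0.05, 20 tests?", close_to(0.0025)),
    "codon": ("Three-letter code of the amino acid ATG encodes?", equals("Met")),
}

# Assumed rule, fixed before testing: switch only if the new model passes
# at least this many more tasks and fails nothing the current model passes.
MIN_GAIN = 2


def passed(replies):
    """Return the names of the tasks these replies pass; a missing reply fails."""
    return {name for name, (_, check) in TASKS.items()
            if check(replies.get(name, ""))}


def decide(current_replies, new_replies):
    """Apply the rule above and return 'switch' or 'stay'."""
    old, new = passed(current_replies), passed(new_replies)
    regressions = old - new
    if not regressions and len(new) - len(old) >= MIN_GAIN:
        return "switch"
    return "stay"


# Made-up replies for illustration, not output from any real model.
current = {"revcomp": "TACGG", "dilution": "0.1", "gc": "66.7",
           "bonferroni": "0.05", "codon": "Met"}
candidate = {"revcomp": "GGCAT", "dilution": "0.1", "gc": "66.7",
             "bonferroni": "0.0025", "codon": "Met"}

print(len(passed(current)), len(passed(candidate)), decide(current, candidate))
# prints: 3 5 switch
```

Writing the rule down before you see any results keeps you from adjusting it to fit a model you already like. Five tasks is a small sample, so treat the outcome as a quick signal, and replace these toy questions with tasks from your own work.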