AI Fluency for Scientists (beta)

A structured program that teaches you how to approach your work in an AI-fluent way.

40 lessons · 3 hr · No completion badge

What you’ll learn

By the end of this course, you’ll be able to:

  • Get help analyzing sensitive data without sharing the data
  • Ask for answers you can check, with the code, assumptions and sources shown
  • Hand off a whole workflow, and test whether you can trust the result

Each lesson takes 2 to 7 minutes, and most of them are hands-on exercises in Claude.

What you will build

  • A workspace where Claude already knows your research, so you stop explaining it
  • An agent that finds the new papers in your field and reports to you every week
  • A five-task benchmark that shows whether a new model is better at your work

Who this course is for

Working scientists in the life sciences: bench, computational or clinical. No AI experience needed.

Lay the groundwork

Before you give an AI your work, plan how you will collaborate with it and decide what data you feel comfortable sharing. By the end of this section you will understand different approaches to collaborating with AI, and you will have your own rules for what to share.
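
One way to turn a sharing rule into practice is to give the AI a description of a table instead of the table itself. The minimal sketch below assumes a CSV file and an allowlist of columns you are willing to name. The function names, the column names and the three sample rows are all made up for illustration, and this is one possible approach rather than the course's method.

```python
import csv
import io


def infer_type(values):
    """Hypothetical helper: label a column "empty", "number" or "text"."""
    filled = [v for v in values if v.strip()]
    if not filled:
        return "empty"
    try:
        for v in filled:
            float(v)  # raises ValueError if the cell is not numeric
    except ValueError:
        return "text"
    return "number"


def describe_table(csv_text, shareable):
    """Hypothetical helper: describe allowlisted columns without any cell values."""
    reader = csv.DictReader(io.StringIO(csv_text))
    rows = list(reader)
    lines = [f"{len(rows)} rows"]
    for name in reader.fieldnames:
        if name not in shareable:
            continue  # columns outside your rule are left out entirely
        values = [row[name] for row in rows]
        missing = sum(1 for v in values if not v.strip())
        lines.append(f"{name}: {infer_type(values)} ({missing} missing)")
    return "\n".join(lines)


# Assumption: made-up sample rows and a made-up sharing rule.
SAMPLE = "patient_id,age,group\nP01,54,treated\nP02,,control\nP03,61,treated\n"
SHAREABLE = {"age", "group"}

print(describe_table(SAMPLE, SHAREABLE))
# 3 rows
# age: number (1 missing)
# group: text (0 missing)
```

A description like this can be enough for an AI to draft analysis code that you then run on your own machine. An allowlist errs on the side of caution, because a new column stays private until you choose to add it.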

Give AI the context and goals it needs

AIs tend to give generic answers unless they have context about your work. This section shows you what an AI needs to know to be helpful, and how to make that context persist between sessions. By the end of this section you will have an AI that already knows your research, your methods and your goals, plus five experiments to try with it.

Build good habits for working with AI

How you work with an AI affects the result as much as what you ask for. These habits apply to any task and any AI tool, and they keep you in control of your work and your decisions. By the end of this section you will have seven habits that get you better results from any AI tool, while the thinking and the decisions stay yours.

  • Lesson 15: Treat the first output as a draft (5 min)

    Iteration is a key AI fluency skill. Assume the first output an AI gives you is a draft. You can give it feedback to make it better, as you would with a colleague.

    In this exercise you will give Claude feedback on your list of five experiments in three ways: vague feedback, specific feedback, and feedback from the perspective of an expert in another field.

    Try it in Claude

    1. Go to your course chat. You will iterate on the five experiments in your experiments file. Start with vague feedback to see how Claude responds.

    In your course chat, paste:

    Show me the five experiments in my experiments file. Then tell me how you would improve these experiments.

    2. Read through Claude's suggestions. They are probably fine, but generic. Without specific direction, an AI tends to offer the statistically most likely improvements, which does not make them the best ones.

    Think on your own

    Ask yourself: Which of the five experiments is the weakest, and what is wrong with it? How would you make it better? Would you improve that experiment, or come up with an entirely different one?

    3. Now give Claude that specific feedback.

    In the same chat:

    I have feedback on these experiments. The weakest experiment is this: [the weakest experiment, and what's wrong with it]

    Based on this feedback, give me some recommended improvements to all the experiments.

    4. Notice that Claude suggested improvements to several experiments, not only the one you gave feedback on. It probably generalized your feedback so it could apply it to the others, too.

    5. Extend the feedback beyond your own expertise. You can guide an AI to improve its own work by having it assess that work through different lenses. Here, you will ask it to review the experiments from the perspective of an expert in behavior change.

    In the same chat:

    If you were a world-class expert in behavior change, focused on helping scientists change how they work by using AI, what recommendations would you give me that would help make these experiments more effective? Remember, my goal is to transform how I work to take advantage of the power of AI.

    6. Now synthesize the conversation and update the experiments. Start by asking Claude to show you the changes so you can decide whether you agree.

    In the same chat, paste:

    Let's actually change these experiments based on the most useful insights from this conversation. Recommend specific changes to the experiments based on that approach. Show me a table: the old experiment, the new experiment, and why you would change it.

    Then, tell Claude to update the file:

    I agree with your changes. Go ahead and update the file.

    Key takeaway

    Assume the first output is a draft. The more specific your feedback, the better the next draft. You can also ask the AI to assess its work from the perspective of an expert in a field you don’t know, and then decide which of its recommendations to keep.
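
The exercise keeps every prompt in the same chat so that each new draft can build on the earlier drafts and your feedback on them. The minimal sketch below shows that pattern as a growing list of messages. Here `ask_model` is a hypothetical stand-in that only counts your prompts (it does not call Claude or any real API), `iterate` is a made-up helper, and the prompts are shortened paraphrases of the ones in the lesson.

```python
def ask_model(messages):
    """Hypothetical stand-in for a real model call: labels the draft by round."""
    rounds = sum(1 for m in messages if m["role"] == "user")
    return f"draft {rounds}"


def iterate(prompts, ask):
    """Hypothetical helper: send prompts in order, all within one conversation."""
    messages = []
    for prompt in prompts:
        messages.append({"role": "user", "content": prompt})
        # The full history goes in, so each reply can use all earlier feedback.
        reply = ask(messages)
        messages.append({"role": "assistant", "content": reply})
    return messages


# Shortened versions of the lesson's first four prompts.
PROMPTS = [
    "How would you improve these experiments?",  # vague
    "The weakest experiment is this: [which one, and why].",  # specific
    "What would an expert in behavior change recommend?",  # outside lens
    "Show a table of old experiment, new experiment and why.",  # synthesis
]

chat = iterate(PROMPTS, ask_model)
print(chat[-1]["content"])  # draft 4
```

The loop stops at the table of proposed changes on purpose. Reading that table and deciding whether to update the file is the step that stays with you.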

Learn to work agentically

In a chat, you direct every step, so the AI saves you time only while you are there. This section shows you how to hand over a whole workflow, and how to know whether you can trust the result. By the end of this section you will have a tested skill that does part of your work the way you would, and an agent that reports on your field every week.

Find the edge of Claude's evolving capabilities

AI capabilities are advancing rapidly. To stay AI fluent, you'll need to keep adapting, keep experimenting, and think bigger about what's possible. By the end of this section you will have a first-hand sense of how far AI can go today, and a more ambitious version of one of your own ideas.

Set benchmarks for the progress that matters to you

New models come out often, and their public scores say little about your own work. This section gives you a repeatable way to measure whether AI is getting better at the tasks you care about, and to decide in advance what you will do when it is. By the end of this section you will have your own benchmark, so when a new model comes out you can tell in minutes whether it is better at your work.
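
As a rough picture of what such a benchmark could look like, the minimal sketch below compares two models on five fixed tasks and applies a decision rule written down in advance. The task names, the 0 to 2 scoring scale, the placeholder scores and the switching rule are all assumptions for illustration, not results and not the course's own benchmark.

```python
# Assumption: hypothetical task names; replace them with your own five tasks.
TASKS = ["summarize_paper", "review_protocol", "debug_script",
         "critique_design", "draft_methods"]

# Assumption: the rule you set in advance is "at least 3 wins and no losses".
MIN_WINS = 3


def compare(current, new):
    """Hypothetical helper: count tasks where the new model scores higher or lower."""
    wins = sum(1 for task in TASKS if new[task] > current[task])
    losses = sum(1 for task in TASKS if new[task] < current[task])
    return wins, losses


def decide(current, new):
    """Hypothetical helper: apply the rule to the two sets of scores."""
    wins, losses = compare(current, new)
    return "switch" if wins >= MIN_WINS and losses == 0 else "keep current"


# Made-up placeholder scores: 0 = unusable, 1 = needs edits, 2 = usable as is.
current_scores = dict(zip(TASKS, [1, 1, 2, 0, 1]))
new_scores = dict(zip(TASKS, [2, 1, 2, 1, 2]))

print(compare(current_scores, new_scores))  # (3, 0)
print(decide(current_scores, new_scores))   # switch
```

Keeping the tasks and the scale fixed is what makes scores comparable from one model to the next. Five tasks is a small sample and outputs can vary between runs, so a close result may be worth scoring again.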