AI Fluency for Scientists (beta)

A structured program that teaches you how to work fluently with AI in your research.

40 lessons · 3 hr · No completion badge

What you’ll learn

By the end of this course, you’ll be able to:

  • Get help analyzing sensitive data without sharing the data
  • Ask for answers you can check, with the code, assumptions and sources shown
  • Hand off a whole workflow, and test whether you can trust the result

Each lesson takes 2 to 7 minutes, and most of them are hands-on exercises in Claude.

What you will build

  • A workspace where Claude already knows your research, so you can stop re-explaining it
  • An agent that finds the new papers in your field and reports to you every week
  • A five-task benchmark that shows whether a new model is better at your work

Who this course is for

Working scientists in the life sciences: bench, computational or clinical. No AI experience needed.

Lay the groundwork

Before you give an AI your work, plan how you will collaborate with it and decide what data you are comfortable sharing. By the end of this section you will understand different approaches to collaborating with AI, and you will have your own rules for what to share.

Give AI the context and goals it needs

AIs tend to give generic answers unless they have context about your work. This section shows you what an AI needs to know to be helpful, and how to make that context persist between sessions. By the end of this section you will have an AI that already knows your research, your methods and your goals, plus five experiments to try with it.

Build good habits for working with AI

How you work with an AI affects the result as much as what you ask for. These habits apply to any task and any AI tool, and they keep you in control of your work and your decisions. By the end of this section you will have seven habits that get you better results from any AI tool, while the thinking and the decisions stay yours.

  • Lesson 18: Try speaking out loud (5 min)

    You can speak to an AI instead of typing. Speaking works well when you want to get thoughts out of your head as quickly as possible, or when you want to think out loud, as you might with a colleague.

    In this exercise you will talk through a problem in your work for two minutes, then see what Claude does with what you said.

    Try it in Claude

    1. Think of a problem you have had in your work recently, or something you have been struggling with. Pick one that your sharing rules allow you to discuss. Don’t plan what you will say about it.

    2. Go to your course chat and click the microphone button. What you say is turned into text in the message box. If you can’t find the button, ask Claude how to turn on dictation.

    3. Start by saying this out loud.

    Say this:

    I want to talk through a problem I've been having. Play back what you're hearing, and give me a suggestion for the best way to move forward.

    1. Set a timer for two minutes and keep talking until it goes off. Don’t tidy your thoughts up first. Say whatever comes to mind, such as why the problem matters, what you have tried, and what worries you.

    2. Press Enter and read what Claude says.

    Key takeaway

    When a problem is tangled, talk it through out loud and ask the AI to play back what it heard. Speech is messier than typing, so check that the playback matches what you meant.

Learn to work agentically

In a chat, you direct every step, so the AI saves you time only while you are there. This section shows you how to hand over a whole workflow, and how to know whether you can trust the result. By the end of this section you will have a tested skill that does part of your work the way you would, and an agent that reports on your field every week.
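
One way to test whether you can trust a handed-off workflow is to run it on cases you have already solved by hand and look at where it disagrees with you. The snippet below is a minimal sketch of that idea, not the course’s own method. The function names, the sample-size task and the three test sentences are all hypothetical, and a simple text pattern stands in for whatever skill you actually build.

```python
import re


def extract_sample_size(methods_text):
    """Hypothetical stand-in for a skill: find a sample size written as 'n = 12'."""
    match = re.search(r"\bn\s*=\s*(\d+)", methods_text, flags=re.IGNORECASE)
    return int(match.group(1)) if match else None


def check_skill(skill, cases):
    """Run the skill on each case and return the ones where it disagrees with you."""
    failures = []
    for text, expected in cases:
        got = skill(text)
        if got != expected:
            failures.append((text, expected, got))
    return failures


# Made-up cases for illustration; the second value is the answer found by hand.
cases = [
    ("Mice were imaged daily (n = 12).", 12),
    ("Samples (N=48) were sequenced.", 48),
    ("Twelve animals were imaged.", 12),  # number written as a word
]

failures = check_skill(extract_sample_size, cases)
print(f"{len(cases) - len(failures)}/{len(cases)} cases matched")  # 2/3 cases matched
for text, expected, got in failures:
    print(f"{text!r}: expected {expected}, got {got}")
```

The failing case is the useful one: it shows a kind of input you should not hand over yet.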

Find the edge of Claude's evolving capabilities

AI capabilities are advancing rapidly. To stay AI-fluent, you’ll need to keep adapting, keep experimenting, and learn to think bigger about what’s possible. By the end of this section you will have a first-hand sense of how far AI can go today, and a more ambitious version of one of your own ideas.

Set benchmarks for the progress that matters to you

New models come out often, and their public scores say little about your own work. This section gives you a repeatable way to measure whether AI is getting better at the tasks you care about, and to decide in advance what you will do when it is. By the end of this section you will have your own benchmark, so when a new model comes out you can tell in minutes whether it is better at your work.
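
As a rough picture of what such a benchmark could look like, the sketch below compares two models on five tasks and applies a decision rule fixed in advance. It is an illustration under assumptions, not the course’s benchmark: the task names, the 0 to 3 scoring scale, the scores and the rule (at least three wins and no losses) are all hypothetical.

```python
# Hypothetical tasks; replace them with five from your own work.
TASKS = ["summarize paper", "debug script", "design control", "check stats", "draft methods"]


def compare(current, candidate, min_wins=3):
    """Compare per-task scores and apply a rule chosen before seeing results.

    Assumed rule: switch only if the candidate wins at least `min_wins`
    tasks and scores lower on none.
    """
    wins = [t for t in TASKS if candidate[t] > current[t]]
    losses = [t for t in TASKS if candidate[t] < current[t]]
    switch = len(wins) >= min_wins and not losses
    return wins, losses, switch


# Made-up scores on an assumed 0 to 3 scale, listed in the same order as TASKS.
current = dict(zip(TASKS, [2, 1, 2, 3, 1]))
candidate = dict(zip(TASKS, [3, 2, 2, 3, 2]))

wins, losses, switch = compare(current, candidate)
print(len(wins), len(losses), switch)  # 3 0 True
```

Keeping the tasks, the scale and the rule the same for every model is what makes the comparison repeatable.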