AI Fluency for Scientists (beta)

A structured program that teaches you to work fluently with AI in your research.

40 lessons · 3 hr · No completion badge

What you’ll learn

By the end of this course, you’ll be able to:
  • Get help analyzing sensitive data without sharing the data
  • Ask for answers you can check, with the code, assumptions and sources shown
  • Hand off a whole workflow, and test whether you can trust the result

Each lesson takes 2 to 7 minutes, and most of them are hands-on exercises in Claude.

What you will build

  • A workspace where Claude already knows your research, so you stop explaining it
  • An agent that finds the new papers in your field and reports to you every week
  • A five-task benchmark that shows whether a new model is better at your work

Who this course is for

Working scientists in the life sciences: bench, computational or clinical. No AI experience needed.

Lay the groundwork

Before you give an AI your work, decide how you will collaborate with it and what data you are comfortable sharing. By the end of this section you will understand different approaches to collaborating with AI, and you will have rules for what you share.

Give AI the context and goals it needs

AIs tend to give generic answers unless they have context about your work. This section shows you what an AI needs to know to be helpful, and how to make that context persist between sessions. By the end of this section you will have an AI that already knows your research, your methods and your goals, plus five experiments to try with it.

Build good habits for working with AI

How you work with an AI affects the result as much as what you ask for. These habits apply to any task and any AI tool, and they keep you in control of your work and your decisions. By the end of this section you will have seven habits that get you better results from any AI tool, while the thinking and the decisions stay yours.

  • Lesson 19: Use AI to model decisions, not to decide (5 min)

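    When you face a choice, use AI to model the decision, not to make it. A decision model is a table that lists the criteria for the choice, how much each criterion counts (its weight), and a score for every option on each criterion. Multiplying each score by its weight and adding up the results gives every option a total. Because the reasoning is laid out where you can check it, you can put the AI to work and still keep control of the decision.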

    In this exercise you will work on a real decision that you face now. You will ask Claude to build a decision model, then ask it for a briefing that helps you make the decision.

    Try it in Claude

    1. Think of a decision you face in your work, with two to four options. For example: which instrument to buy, which method to use, or which journal to submit to. Pick one that your sharing rules allow you to discuss.

    2. Go to your course chat and ask Claude to build a decision model. You should get a table with a row for each option, a column for each criterion, a total score, and a recommendation.

       I need to decide [a decision you face in your work, and the options].

       Build a decision model for this choice. Use your own judgment to pick the criteria and give each one a weight. Score every option, show me the table, and recommend one.

    3. Ask Claude for a briefing to help you make the decision. A decision model rests on assumptions. The briefing should tell you what they are and what would make them wrong.

       In the same chat:

       Prepare a short briefing to help me make this decision. Include the assumptions your model relies on, and the circumstances that, if true, would undermine those assumptions.

    4. Make the decision. The model and the briefing inform that choice, but the choice is yours.

    Key takeaway

    Use AI to model a decision, not to make it. Ask for the criteria, the weights and the scores behind any recommendation, and for the circumstances that would undermine it. Then decide for yourself.

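If you want to check the arithmetic behind a decision model yourself, here is a minimal sketch. It assumes each total is a weighted sum, that weights add up to 1, and that a higher score is always better. The instruments, criteria, weights, scores and function names are all hypothetical. The sketch also tests one kind of assumption: how far a single weight has to move before the recommendation changes.

```python
# Hypothetical example: all criteria, weights and scores are made up.
# Assumption: weights sum to 1.
weights = {"cost": 0.2, "throughput": 0.3, "data quality": 0.5}

# Assumption: scores run from 1 to 5 and higher is better,
# so a cheap instrument gets a high "cost" score.
scores = {
    "Instrument A": {"cost": 5, "throughput": 2, "data quality": 3},
    "Instrument B": {"cost": 2, "throughput": 5, "data quality": 4},
}


def totals(weights, scores):
    """Return the weighted sum of scores for each option."""
    return {
        option: sum(weights[c] * row[c] for c in weights)
        for option, row in scores.items()
    }


def recommend(weights, scores):
    """Return the option with the highest total."""
    result = totals(weights, scores)
    return max(result, key=result.get)


def reweight(weights, criterion, new_weight):
    """Set one weight and rescale the others so the sum stays 1."""
    scale = (1 - new_weight) / (1 - weights[criterion])
    return {
        c: new_weight if c == criterion else w * scale
        for c, w in weights.items()
    }


def tipping_point(weights, scores, criterion):
    """Return the weight nearest the current one (in steps of 0.01) that
    changes the recommendation, or None if no weight changes it."""
    baseline = recommend(weights, scores)
    flips = [
        p / 100
        for p in range(101)
        if recommend(reweight(weights, criterion, p / 100), scores) != baseline
    ]
    return min(flips, key=lambda w: abs(w - weights[criterion]), default=None)


for option, total in totals(weights, scores).items():
    print(f"{option}: {total:.2f}")
print("Recommended:", recommend(weights, scores))
for criterion in weights:
    print(criterion, "tips at", tipping_point(weights, scores, criterion))
```

With these made-up numbers, Instrument B wins 3.90 to 3.10, but Instrument A takes over once cost carries a weight of 0.37 instead of 0.2. Whether cost matters that much to your lab is a question only you can answer.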

Learn to work agentically

In a chat, you direct every step, so the AI saves you time only while you are there. This section shows you how to hand over a whole workflow, and how to know whether you can trust the result. By the end of this section you will have a tested skill that does part of your work the way you would, and an agent that reports on your field every week.

Find the edge of Claude's evolving capabilities

AI capabilities are advancing rapidly. To stay AI-fluent, you'll need to keep adapting, keep an experimental mindset, and learn to think bigger about what's possible. By the end of this section you will have a first-hand sense of how far AI can go today, and a more ambitious version of one of your own ideas.

Set benchmarks for the progress that matters to you

New models come out often, and their public scores say little about your own work. This section gives you a repeatable way to measure whether AI is getting better at the tasks you care about, and to decide in advance what you will do when it is. By the end of this section you will have your own benchmark, so when a new model comes out you can tell in minutes whether it is better at your work.
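
One way to picture such a benchmark is the minimal sketch below, which is not the course's own method. It assumes you grade each model's answers by hand on five fixed tasks and write down your rule for switching before you see the results. The tasks, the grading scale, the grades, the rule and the function name are all hypothetical.

```python
# Hypothetical grades on five fixed tasks.
# Assumption: you grade by hand, 0 = unusable, 1 = needs edits, 2 = usable as is.
current_model = {
    "summarize a paper": 2,
    "debug an analysis script": 1,
    "plan an experiment": 1,
    "draft a methods paragraph": 2,
    "check a statistical test": 0,
}
new_model = {
    "summarize a paper": 2,
    "debug an analysis script": 2,
    "plan an experiment": 1,
    "draft a methods paragraph": 2,
    "check a statistical test": 1,
}


def should_switch(current, candidate, min_gain=2):
    """Hypothetical rule fixed in advance: switch only if the total grade
    rises by at least min_gain and no single task gets worse."""
    if current.keys() != candidate.keys():
        raise ValueError("Both models must be graded on the same tasks")
    changes = [candidate[task] - current[task] for task in current]
    return sum(changes) >= min_gain and min(changes) >= 0


print("Switch to the new model:", should_switch(current_model, new_model))
```

Fixing the rule first keeps a good first impression from moving the goalposts. Five tasks is a small sample, so it may be worth running each task more than once before you trust a narrow gap.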