AI Fluency for Scientists (beta)

A structured program that teaches you how to approach your work in an AI-fluent way.

40 lessons · 3 hr · No completion badge

What you’ll learn

By the end of this course, you’ll be able to:

  • Get help analyzing sensitive data without sharing the data
  • Ask for answers you can check, with the code, assumptions and sources shown
  • Hand off a whole workflow, and test whether you can trust the result

Each lesson takes 2 to 7 minutes, and most of them are hands-on exercises in Claude.

What you will build

  • A workspace where Claude already knows your research, so you stop explaining it
  • An agent that finds the new papers in your field and reports to you every week
  • A five-task benchmark that shows whether a new model is better at your work

Who this course is for

Working scientists in the life sciences: bench, computational or clinical. No AI experience needed.

Lay the groundwork

Before you give an AI your work, plan how you will collaborate with it and decide what data you are comfortable sharing. By the end of this section you will understand the different ways to collaborate with AI, and you will have your own rules for what to share.

Give AI the context and goals it needs

AIs tend to give generic answers unless they have context about your work. This section shows you what an AI needs to know to be helpful, and how to make that context persist between sessions. By the end of this section you will have an AI that already knows your research, your methods and your goals, plus five experiments to try with it.

Build good habits for working with AI

How you work with an AI affects the result as much as what you ask for. The habits in this section apply to any task and any AI tool. By the end of this section you will have seven habits that get you better results, while the thinking and the decisions stay yours.

Learn to work agentically

In a chat, you direct every step, so the AI saves you time only while you are there. This section shows you how to hand over a whole workflow, and how to know whether you can trust the result. By the end of this section you will have a tested skill that does part of your work the way you would, and an agent that reports on your field every week.

  • Lesson 27: Write an eval for your skill (5 min)

    An eval is a reusable way to tell whether your skill did a good job. It names the attributes of a good output, and says what passing looks like for each one. You know what good looks like in your work, so write the first version yourself.

    In this exercise you will write an eval for your skill, ask Claude to help you improve it, and use it to grade a result.

    A real eval

    This eval is for an AI that reviews clinical trial documents and flags possible errors. Each error it flagged was graded against seven criteria. Here are three of them.

    What it checks | Passes when
    --- | ---
    Is the error real? | The document’s own text proves the error. For example, two sections give different sample sizes.
    Does it affect the results? | Correcting it would change the trial’s rule for declaring success, its stated statistical power, or the width of its confidence intervals.
    Is it a mistake, not a choice? | It looks like an oversight. If the document explains the choice, or a careful author could reasonably have made it on purpose, it fails.
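
    A criterion with a concrete pass rule can sometimes be checked mechanically. Here is a minimal sketch of the sample-size example from “Is the error real?”, assuming sample sizes are written like “N = 120”. The function name, the pattern and the section text are all made up for illustration. This is not how the real eval was graded.

```python
import re

# Assumption: sample sizes appear as "N = 120" or "n=120".
SAMPLE_SIZE = re.compile(r"\bn\s*=\s*(\d+)", re.IGNORECASE)


def sample_sizes_conflict(sections):
    """Hypothetical check: return (passed, evidence) for a flagged mismatch."""
    evidence = {}
    for name, text in sections.items():
        sizes = sorted({int(n) for n in SAMPLE_SIZE.findall(text)})
        if sizes:  # skip sections that state no sample size
            evidence[name] = sizes
    # Pass only when at least two sections state different sets of numbers.
    passed = len({tuple(sizes) for sizes in evidence.values()}) > 1
    return passed, evidence


# Made-up document text, for illustration only.
document = {
    "Synopsis": "We will enroll N = 120 participants.",
    "Background": "Earlier work motivated this design.",
    "Statistical methods": "The analysis assumes n=132.",
}
print(sample_sizes_conflict(document))
# (True, {'Synopsis': [120], 'Statistical methods': [132]})
```

    The check returns its evidence along with the grade, so you can confirm it yourself. It cannot answer the other two questions. If the document explains that the larger number allows for dropout, the mismatch is a choice, and it fails “Is it a mistake, not a choice?”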

    Write your eval

    Write three attributes of a good output from your skill. After each one, write a line that says what passing looks like.

    1. Go to your course chat. Ask Claude to help you improve what you wrote.

    Here is an eval I wrote for my [name of your skill] skill:

    [your eval]

    How would you improve it? Point out any line that two people could grade differently, and anything important I left out. Suggest changes, but don't rewrite it for me.

    1. Decide which suggestions to take. Edit your eval in the box above. Claude’s suggestions are advice, and you decide what counts as good.

    2. Start a new chat, so that Claude has only the skill to go on. Before you send your first message, turn memory off for this chat only, if it’s on. See how in the Help Center. Run the skill.

    In the new chat:

    Make up a realistic input for my [name of your skill] skill and show it to me. Then use the skill on it.

    1. Grade the result yourself, then ask Claude to grade it. Where the two of you disagree, the line is too vague, so rewrite it.

    In the same chat:

    Grade that result against this eval:

    [your eval]

    Give me pass or fail for each line, with the evidence.

    1. Save the eval with the skill.

    In the same chat:

    Add the final eval to the end of my [name of your skill] skill, under the heading “How to check the result.” Then show me the instructions.
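
    The grading step comes down to comparing two sets of pass or fail marks. The sketch below shows one way to do it, assuming you record each grade as True for pass and False for fail. The function name, the eval lines and the grades are hypothetical.

```python
def lines_to_rewrite(your_grades, claude_grades):
    """Hypothetical helper: list the eval lines the two graders disagree on."""
    # Both graders must have graded exactly the same eval lines.
    if your_grades.keys() != claude_grades.keys():
        raise ValueError("The two sets of grades cover different eval lines.")
    return [
        line
        for line, grade in your_grades.items()
        if grade != claude_grades[line]
    ]


# Made-up eval lines and grades (assumption: True = pass, False = fail).
mine = {
    "Every claim cites a source": True,
    "The summary is clear": False,
    "Units are stated for every value": True,
}
claude = {
    "Every claim cites a source": True,
    "The summary is clear": True,
    "Units are stated for every value": True,
}
print(lines_to_rewrite(mine, claude))
# ['The summary is clear']
```

    “The summary is clear” is the kind of line two graders can read differently. A version such as “The summary states the main finding in its first sentence” is easier to grade the same way twice.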

    Key takeaway

    An eval is a reusable way to tell whether a result is good. Write it yourself first, because you know what good looks like. Then use AI to make it sharper.

Find the edge of Claude's evolving capabilities

AI capabilities are advancing rapidly. To stay AI-fluent, you'll need to keep adapting, keep experimenting, and think bigger about what's possible. By the end of this section you will have a first-hand sense of how far AI can go today, and a more ambitious version of one of your own ideas.

Set benchmarks for the progress that matters to you

New models come out often, and their public scores say little about your own work. This section gives you a repeatable way to measure whether AI is getting better at the tasks you care about, and to decide in advance what you will do when it is. By the end of this section you will have your own benchmark, so when a new model comes out you can tell in minutes whether it is better at your work.
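
As a rough sketch of what such a benchmark could look like, the example below scores five tasks by how many eval lines each model passes, and applies a rule chosen before seeing the results. The task names, the scores and the rule itself are assumptions for illustration, not the course's method.

```python
# Assumption: a rule fixed in advance. Switch only if the new model passes
# at least this many more eval lines in total and is worse on no task.
MIN_GAIN = 2


def compare_models(current, new):
    """Hypothetical helper: return (total gain, tasks that got worse, switch?)."""
    gain = sum(new.values()) - sum(current.values())
    worse = [task for task in current if new[task] < current[task]]
    return gain, worse, gain >= MIN_GAIN and not worse


# Made-up scores: eval lines passed, out of three per task.
current_model = {"paper summary": 2, "stats review": 1, "protocol draft": 3,
                 "figure legend": 2, "code review": 1}
new_model = {"paper summary": 3, "stats review": 2, "protocol draft": 3,
             "figure legend": 2, "code review": 2}
print(compare_models(current_model, new_model))
# (3, [], True)
```

Checking each task separately keeps a higher total from hiding a drop on a task you rely on. A model's output can vary between runs, so a small gain is worth confirming with a repeat run.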