AI Fluency for Scientists (beta)

A structured program that teaches you how to approach your work in an AI-fluent way.

40 lessons · 3 hr · No completion badge

What you’ll learn

By the end of this course, you’ll be able to:

  • Get help analyzing sensitive data without sharing the data
  • Ask for answers you can check, with the code, assumptions and sources shown
  • Hand off a whole workflow, and test whether you can trust the result

Each lesson takes 2 to 7 minutes, and most of them are hands-on exercises in Claude.

What you will build

  • A workspace where Claude already knows your research, so you stop explaining it
  • An agent that finds the new papers in your field and reports to you every week
  • A five-task benchmark that shows whether a new model is better at your work

Who this course is for

Working scientists in the life sciences: bench, computational or clinical. No AI experience needed.

Lay the groundwork

Before you give an AI your work, plan how you will collaborate with it and decide what data you are comfortable sharing. By the end of this section you will understand the different approaches to collaborating with AI, and you will have rules for what you share.

Give AI the context and goals it needs

AIs tend to give generic answers unless they have context about your work. This section shows you what an AI needs to know to be helpful, and how to make that context persist between sessions. By the end of this section you will have an AI that already knows your research, your methods and your goals, plus five experiments to try with it.

Build good habits for working with AI

How you work with an AI affects the result as much as what you ask for. These habits apply to any task and any AI tool, and they keep you in control of your work and your decisions. By the end of this section you will have seven habits that get you better results from any AI tool, while the thinking and the decisions stay yours.

  • Lesson 20: Write with AI, and stay accountable for what you send (7 min)

    AI can help you communicate, but you are still responsible for anything you send. You should not expect someone to put more time into reading something than you put into writing it.

    To write well with AI, you need to be involved at every stage. In this exercise you will start a one-page memo about what will look most different about your work a year from now, and how you will experiment your way there. You will work through it with Claude in stages: first the structure, then the thesis, then one paragraph at a time. You will give feedback at each stage.

    Try it in Claude

    Three rules for writing with AI:

    • You are accountable. Your name is on the message, so every claim in it is yours to defend.
    • Read everything before you send it. That includes anything Claude drafted, shortened or rephrased.
    • Work in pieces and in rounds. Start with the structure, then work on each piece, then on the whole thing. Give feedback every time.

    First, choose your reader

    Who should read your memo? Choose one reader, and put that reader in place of [your reader] in the first prompt.

    1. Go to your course chat. Start with the structure, not with a draft. Send this prompt:

       I want to write a one-page memo for [your reader]. It should say what will look most different about my work a year from now, and how I will experiment my way there. Build on what you know about my work from this conversation.

       Don't draft it. First ask me up to three questions about what I want to say, one at a time. Then propose two different structures, each as a short outline, and tell me what each one emphasizes.

    2. Answer Claude’s questions. This is easier if you speak your answers instead of typing them. You should then get two outlines. Pick the one that fits what you want to say, and tell Claude what you would change in it.

    3. Ask Claude for a thesis statement. This is the one point the memo has to make. Tell Claude what you agree with and what you disagree with, until the statement says what you mean.

       In the same chat:

       Propose a thesis statement for the memo, in one or two sentences. Don't draft anything else yet.

    4. Practice balancing your own thinking with the AI's help. One way is to write the introduction yourself and then ask the AI to edit it. Write the first paragraph of your memo and share it with Claude.

       In the same chat:

       Edit this for clarity.

    5. Now write the next paragraph. This time, ask Claude for ways to make your writing better. Share the new paragraph with Claude.

       In the same chat:

       I want this paragraph to be the best that it can possibly be. What are three things I may not be considering that would help me get there?

    6. We'll stop here for this exercise. If you'd like to finish your memo, keep going one paragraph at a time.

    Key takeaway

    To write well with AI, stay involved at every stage: first the structure, then each piece, then the whole thing. Remember, you remain accountable for what you send.

Learn to work agentically

In a chat, you direct every step, so the AI saves you time only while you are there. This section shows you how to hand over a whole workflow, and how to know whether you can trust the result. By the end of this section you will have a tested skill that does part of your work the way you would, and an agent that reports on your field every week.

Find the edge of Claude's evolving capabilities

AI capabilities are advancing rapidly. To be truly AI-literate, you'll need to keep adapting, keep experimenting, and learn to think bigger about what's possible. By the end of this section you will have a first-hand sense of how far AI can go today, and a more ambitious version of one of your own ideas.

Set benchmarks for the progress that matters to you

New models come out often, and their public scores say little about your own work. This section gives you a repeatable way to measure whether AI is getting better at the tasks you care about, and to decide in advance what you will do when it is. By the end of this section you will have your own benchmark, so when a new model comes out you can tell in minutes whether it is better at your work.
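
To make "decide in advance" concrete, here is a minimal sketch of how a five-task benchmark could turn scores into a decision. It is not the course's own method. The 0 to 2 scoring scale, the task names, the scores, the MIN_GAIN threshold and the decide function are all assumptions made up for illustration.

```python
# Assumption: you score each answer by hand on a hypothetical scale:
# 0 = wrong, 1 = usable after fixes, 2 = usable as is.

# Hypothetical rule, fixed before testing: switch models only if the total
# rises by at least this many points and no task gets worse.
MIN_GAIN = 2


def decide(current, candidate, min_gain=MIN_GAIN):
    """Return (decision, total gain, tasks where the new model scored lower)."""
    if current.keys() != candidate.keys():
        raise ValueError("score both models on the same tasks")
    gain = sum(candidate.values()) - sum(current.values())
    worse = sorted(task for task in current if candidate[task] < current[task])
    decision = "switch" if gain >= min_gain and not worse else "stay"
    return decision, gain, worse


# Placeholder task names and made-up scores, not real results.
current_model = {"summarize paper": 1, "draft protocol": 1, "debug script": 0,
                 "explain figure": 2, "check statistics": 1}
new_model = {"summarize paper": 2, "draft protocol": 1, "debug script": 1,
             "explain figure": 2, "check statistics": 1}

print(decide(current_model, new_model))  # ('switch', 2, [])
```

Writing the rule down before you see any scores keeps one impressive answer from making the decision for you. Listing the tasks that got worse matters too, because a higher total can hide a drop on the task you rely on most.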